4 min read

Advancing your firm’s AI maturity

Two investment firms can equip the same number of people with access to Claude and see different results. What an analyst gets from Claude depends on what the firm has built around it: which systems Claude can read and write, how much of the work it is trusted to finish, and whether the team’s best methods are written down where everyone can run them. In the deployments we see, impact grows with the complexity of the work Claude can do, and that complexity grows with the access and trust the firm has extended to Claude. The maturity model below makes the progression visible: where your firm stands today, and what it needs to do to get to the next level.

The AI maturity curve

Individual tasks. People prompt Claude on single tasks, with connectors to their own tools. To move up, senior people write the team’s methods down as skills.

Team workflows. The team’s expertise is written as skills and plugins that everyone runs. To move up, the firm connects Claude to the team’s systems, records baselines, and builds evals from the team’s real work.

Department KPIs. Departments rebuild workflows as plugins or managed agents tied to a KPI, and Claude does the work while a person checks it. To move up, the evals must show that the agent meets the owner’s standard, and governance must cover who publishes skills, what data each workflow reaches, and who owns the results.

Core business processes. Claude runs the process, and a person reviews the exceptions and approves the results before they’re acted on.

Firms hand work to Claude in stages. A process moves to the next stage once its evals show that the agent’s work meets the standard set by the process owner. Every example in this guide assumes that a person reviews and approves the work before it goes to a client, gets filed, or is acted on.
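
That eval gate can be sketched as a simple rule. This is a minimal sketch, assuming each eval case is graded pass or fail and the owner’s standard is a minimum pass rate. The function name, the threshold, and the sample results are hypothetical, and a real standard may use richer measures than a single rate.

```python
from enum import IntEnum


class Stage(IntEnum):
    """The four stages of the maturity curve, in order."""
    INDIVIDUAL_TASKS = 1
    TEAM_WORKFLOWS = 2
    DEPARTMENT_KPIS = 3
    CORE_PROCESSES = 4


def next_stage(stage: Stage, eval_results: list[bool],
               required_pass_rate: float) -> Stage:
    """Hypothetical gate: promote one stage only if evals meet the standard."""
    if not eval_results:
        return stage  # No eval evidence, so the process stays where it is.
    # Assumption: the owner's standard is a minimum pass rate.
    pass_rate = sum(eval_results) / len(eval_results)
    if pass_rate < required_pass_rate:
        return stage
    # Move up one stage at a time, stopping at the top of the curve.
    return Stage(min(stage + 1, Stage.CORE_PROCESSES))


# Illustrative values only: 19 of 20 cases pass against a 90% standard.
results = [True] * 19 + [False]
promoted = next_stage(Stage.DEPARTMENT_KPIS, results, required_pass_rate=0.9)
print(promoted.name)  # CORE_PROCESSES
```

The threshold is a parameter because the owner sets the standard for each process, so two processes at the same firm can sit at different stages.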

Most firms start by giving employees a chat assistant for drafting emails or doing research. The firms that move up the curve connect Claude to the systems their teams use and trust it with more complex work. Employees build fluency, progressing from using Claude on single tasks to running several workflows in parallel. At the higher levels, departments rebuild workflows as plugins or managed agents tied to a KPI. The end state is Claude running a process end to end, with a person checking the exceptions and a sample of the rest.
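
One way to picture that end state is a review queue that holds every exception plus a random sample of routine work. This is a minimal sketch, assuming each item already carries an exception flag. The `WorkItem` type, the `review_queue` function, and the 25% sample rate are hypothetical.

```python
import math
import random
from dataclasses import dataclass


@dataclass(frozen=True)
class WorkItem:
    """Hypothetical unit of work that Claude has completed."""
    item_id: int
    is_exception: bool  # Assumption: flagged by an upstream check.


def review_queue(items: list[WorkItem], sample_rate: float,
                 rng: random.Random) -> list[WorkItem]:
    """Return all exceptions plus a random sample of the remaining items."""
    if not 0.0 <= sample_rate <= 1.0:
        raise ValueError("sample_rate must be between 0 and 1")
    exceptions = [item for item in items if item.is_exception]
    routine = [item for item in items if not item.is_exception]
    # Round up so a nonzero rate on a small batch still samples an item.
    sample_size = min(len(routine), math.ceil(len(routine) * sample_rate))
    return exceptions + rng.sample(routine, sample_size)


# Illustrative batch: every fifth item is an exception (20 of 100).
batch = [WorkItem(i, is_exception=(i % 5 == 0)) for i in range(100)]
queue = review_queue(batch, sample_rate=0.25, rng=random.Random(7))
print(len(queue))  # 40: 20 exceptions plus 20 of the 80 routine items
```

The random sample matters because it can surface errors that the exception check failed to flag. This queue only decides which items get a close look; a person still approves the results before they are acted on.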

Firms need to establish governance that defines who can publish skills, what data each workflow can reach, and who owns the results. This investment continues throughout the life of the program.
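
Those three questions can be recorded as one policy per workflow. This is a minimal sketch, not a Claude feature or API: the `WorkflowPolicy` type, the role names, and the data source names are all hypothetical.

```python
from dataclasses import dataclass


@dataclass(frozen=True)
class WorkflowPolicy:
    """Hypothetical governance record for a single workflow."""
    owner: str                    # Who owns the results.
    publishers: frozenset[str]    # Who can publish skills.
    data_sources: frozenset[str]  # What data the workflow can reach.

    def can_publish(self, role: str) -> bool:
        """Allow publishing only for roles listed in the policy."""
        return role in self.publishers

    def can_reach(self, source: str) -> bool:
        """Deny any data source that is not explicitly listed."""
        return source in self.data_sources


# Illustrative names only.
policy = WorkflowPolicy(
    owner="head_of_research",
    publishers=frozenset({"senior_analyst"}),
    data_sources=frozenset({"research_notes", "market_data"}),
)
print(policy.can_publish("senior_analyst"))  # True
print(policy.can_reach("client_records"))    # False
```

The sketch denies by default, so widening a workflow’s access requires an explicit change to its policy that someone can review.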