Back office: Engineering, data, and security

Engineering and data teams build the systems that other teams’ agents depend on, and they work with Claude more than any other team. They write code with it, and they rebuild the firm’s systems and data so that agents can work with those too.

Main use cases

Running Claude Code under the firm’s controls

Developers and quants work in Claude Code with per-user attribution, sandboxing, and a shared library of approved skills. Analysts, operators, and support staff are starting to work in it too.
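
This is a minimal sketch that illustrates two of these controls, per-user attribution and an approved-skill library, with a simple allowlist check and a log entry. The skill names, user names, and the request_skill function are hypothetical and are not Claude Code settings or APIs. Sandboxing is left out because it depends on isolating the execution environment, not on a check like this one.

```python
# Hypothetical skill names, for illustration only.
APPROVED_SKILLS = {"pnl-recon", "house-style-review"}


def request_skill(user: str, skill: str, audit_log: list) -> bool:
    """Hypothetical gate: allow only approved skills and record who asked."""
    if not user:
        # Every request must be attributable to a named user.
        raise ValueError("request has no user identity")
    allowed = skill in APPROVED_SKILLS
    # Record denied requests as well as allowed ones.
    audit_log.append({"user": user, "skill": skill, "allowed": allowed})
    return allowed


log = []
request_skill("quant-a", "pnl-recon", log)
request_skill("analyst-b", "unreviewed-scraper", log)
for entry in log:
    print(entry)
```

Logging denials as well as approvals gives reviewers a record of which unapproved skills people are asking for.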

Building systems for agents as well as people

Most systems of record were built for a person looking at a screen. Data teams now make tick stores, the security master, positions, the deal pipeline, portfolio-company metrics, and data warehouses available to agents as tools, with access set by team and business unit. They connect Claude to these systems through the Model Context Protocol (MCP), and each agent gets only the access its task needs. New systems are designed so that an agent can work with them as easily as a person can.
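
One way to picture the two layers of access is a minimal sketch, assuming the team’s grant sets a ceiling and the task narrows it further. The team names, tool names, and the tools_for function are hypothetical. The sketch shows only the scoping logic and does not use an MCP library.

```python
# Hypothetical teams and tool names, for illustration only.
TEAM_GRANTS = {
    "risk": {"positions.read", "security_master.read", "ticks.read"},
    "deals": {"deal_pipeline.read", "portfolio_metrics.read"},
}


def tools_for(team: str, task_needs: set) -> frozenset:
    """Hypothetical helper: return the tools to expose to one agent."""
    granted = TEAM_GRANTS.get(team, set())  # unknown teams get nothing
    missing = task_needs - granted
    if missing:
        # Refuse the task rather than widen the team's access.
        raise PermissionError(f"{team} is not granted: {sorted(missing)}")
    # Expose only what the task needs, not the team's whole grant.
    return frozenset(task_needs)


exposed = tools_for("risk", {"positions.read"})
print(sorted(exposed))  # ['positions.read']
```

The risk team here can also read the security master and tick data, but an agent whose task needs only positions never sees those tools.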

Modernizing legacy systems

Agents work best on systems they can read, so modernization starts with Claude mapping a legacy system and pulling out the business rules buried in its code. From there, the firm can upgrade the system in place, port it module by module, or rebuild it on a modern architecture. On each path, the firm runs the old and new versions side by side to confirm that their outputs match. Refactors can run overnight across fleets of agents, each in an isolated workspace with a budget cap.

Anthropic’s code modernization plugin packages these steps. More ready-made plugins are in the plugin directory and in the financial services and knowledge work marketplaces.
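
The side-by-side run can be sketched as feeding the same inputs to both versions and listing every case where they disagree. This is a minimal sketch, assuming a hypothetical fee rule of 0.1% with a 5.00 minimum. The function names and numbers are invented for illustration and do not come from the plugin. The ported version deliberately drops the minimum, to show how a buried business rule surfaces.

```python
from decimal import Decimal, ROUND_HALF_UP

CENT = Decimal("0.01")
RATE = Decimal("0.001")  # hypothetical 0.1% fee rate


def legacy_fee(notional: Decimal) -> Decimal:
    # Hypothetical buried rule: the fee is never below 5.00.
    fee = max(notional * RATE, Decimal("5"))
    return fee.quantize(CENT, rounding=ROUND_HALF_UP)


def ported_fee(notional: Decimal) -> Decimal:
    # Deliberately omits the minimum so the comparison finds a difference.
    return (notional * RATE).quantize(CENT, rounding=ROUND_HALF_UP)


def parallel_run(old, new, inputs):
    """Run both versions on each input and return the mismatches."""
    mismatches = []
    for value in inputs:
        old_out, new_out = old(value), new(value)
        if old_out != new_out:
            mismatches.append((value, old_out, new_out))
    return mismatches


cases = [Decimal("1000"), Decimal("5000"), Decimal("20000")]
diffs = parallel_run(legacy_fee, ported_fee, cases)
for value, old_out, new_out in diffs:
    print(f"{value}: old={old_out} new={new_out}")  # 1000: old=5.00 new=1.00
```

The comparison is only as good as its inputs: without a small notional in the test set, the missing minimum would go unnoticed.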

Working with Claude across the software lifecycle

Engineers work with Claude at each stage of the software lifecycle. Claude writes code along with unit and smoke tests, reviews changes, and checks those changes for security issues. Security teams work with it in red-team, blue-team, and purple-team exercises, and agents enrich and triage alerts for the security operations team.
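
Enrichment adds context to a raw alert, and triage uses that context to decide what an analyst sees first. This is a minimal sketch, assuming a hypothetical asset inventory and a 0 to 10 severity scale. The host names and thresholds are invented, and a fixed rule stands in for the judgment an agent would apply.

```python
# Hypothetical asset inventory, for illustration only.
ASSETS = {
    "db-positions-01": {"owner": "data-platform", "critical": True},
    "laptop-042": {"owner": "desktop-support", "critical": False},
}


def enrich(alert: dict) -> dict:
    """Attach the owner and criticality of the affected host."""
    # Treat unknown hosts as critical so they are not under-prioritized.
    asset = ASSETS.get(alert["host"], {"owner": "unknown", "critical": True})
    return {**alert, **asset}


def triage(alert: dict) -> str:
    """Escalate severe alerts, with a lower bar for critical hosts."""
    threshold = 4 if alert["critical"] else 7  # assumed thresholds
    return "escalate" if alert["severity"] >= threshold else "queue"


alerts = [
    {"host": "db-positions-01", "severity": 5},
    {"host": "laptop-042", "severity": 5},
]
decisions = [triage(enrich(a)) for a in alerts]
print(decisions)  # ['escalate', 'queue']
```

Both alerts arrive with the same severity, and only the added context separates them.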

Outcome: Engineering teams build more, and junior engineers start from the firm’s house standard. The security team can inspect the controls around Claude.