Back office: Fund finance and treasury

In fund finance, good places to start are the month-end close and a shadow net asset value (NAV) calculation checked against the fund administrator’s figure. Because this work follows set rules, runs in Excel, and is audited, it suits Claude for Excel (alongside the rest of the Claude for M365 suite) paired with fund-administration skills.

Main use cases

Preparing the month-end close for review

The finance team saves its month-end checklist as a skill. Claude works through it using the firm’s books or shadow books and the administrator’s extracts, and prepares the accruals, roll-forwards, allocations, draft journal entries, variance commentary, and close report for the team to review. Anthropic’s finance plugin is a starting point for journal entries, reconciliations, and variance analysis.
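
To make one checklist step concrete, here is a minimal sketch of an expense accrual, its draft journal entry, the liability roll-forward, and a variance check against the administrator’s extract. The function names, account names, 365-day basis, tolerance, and amounts are all hypothetical and do not come from the finance plugin; a fund’s own accounting policy would set them.

```python
from dataclasses import dataclass
from decimal import Decimal, ROUND_HALF_UP

CENT = Decimal("0.01")


@dataclass(frozen=True)
class JournalLine:
    account: str
    debit: Decimal
    credit: Decimal


def accrue(annual_cost, days, day_basis=365):
    """Straight-line accrual for the period (assumption: 365-day basis)."""
    return (annual_cost * days / day_basis).quantize(CENT, rounding=ROUND_HALF_UP)


def draft_entry(amount):
    """Debit the expense, credit the liability (hypothetical account names)."""
    zero = Decimal("0.00")
    return [
        JournalLine("Audit fee expense", amount, zero),
        JournalLine("Accrued audit fee", zero, amount),
    ]


def roll_forward(opening, accrued, paid):
    """Closing liability = opening balance + new accrual - cash paid."""
    return opening + accrued - paid


def variance(shadow, admin, tolerance):
    """Return the difference and whether it is large enough to need commentary."""
    diff = shadow - admin
    return diff, abs(diff) > tolerance


# Hypothetical amounts for a 30-day month.
accrued = accrue(Decimal("73000"), days=30)
entry = draft_entry(accrued)
closing = roll_forward(Decimal("12000.00"), accrued, Decimal("10000.00"))
diff, needs_comment = variance(closing, Decimal("8250.00"), Decimal("100"))
print(accrued, closing, diff, needs_comment)  # 6000.00 8000.00 -250.00 True
```

Decimal arithmetic is used instead of floating point so that amounts stay exact to the cent. The entry remains a draft until the team reviews it.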

Checking the administrator’s NAV

Code reconciles positions, prices, accruals, and fees against the administrator’s NAV, and agents propose a root cause for each break (an item where the two sets of figures disagree). For private holdings, agents assemble a valuation support pack, including comparables and a memo, for the valuation committee. Before the capital-account statements are distributed, Claude ties each one to the NAV pack and flags mismatches.
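
The position and price part of that reconciliation might look like the sketch below. It assumes each side is a table of security identifier to (quantity, price) in one currency, and it splits each value difference into a quantity effect and a price effect so an agent has a starting point for the root cause. The function names, break labels, tolerance, and sample data are hypothetical.

```python
from decimal import Decimal as D


def reconcile(shadow, admin, tolerance):
    """Return (security, break type, NAV impact) rows, impact = shadow - admin.

    Assumption: both inputs map security id -> (quantity, price), single currency.
    """
    breaks = []
    for sec in sorted(shadow.keys() | admin.keys()):
        if sec not in admin:
            qty, px = shadow[sec]
            breaks.append((sec, "missing at administrator", qty * px))
            continue
        if sec not in shadow:
            qty, px = admin[sec]
            breaks.append((sec, "missing in shadow books", -qty * px))
            continue
        (q_s, p_s), (q_a, p_a) = shadow[sec], admin[sec]
        # The two effects sum to q_s * p_s - q_a * p_a.
        qty_effect = (q_s - q_a) * p_a
        px_effect = (p_s - p_a) * q_s
        # Test each effect on its own so offsetting errors are still reported.
        if abs(qty_effect) > tolerance:
            breaks.append((sec, "quantity", qty_effect))
        if abs(px_effect) > tolerance:
            breaks.append((sec, "price", px_effect))
    return breaks


def tie_out(statements, nav_pack):
    """List investors whose statement balance differs from the NAV pack."""
    investors = sorted(statements.keys() | nav_pack.keys())
    return [i for i in investors if statements.get(i) != nav_pack.get(i)]


# Hypothetical holdings and balances.
shadow = {"AAA": (D(100), D("50")), "BBB": (D(200), D("10.25")), "CCC": (D(10), D("99"))}
admin = {"AAA": (D(100), D("50")), "BBB": (D(200), D("10.00"))}
breaks = reconcile(shadow, admin, tolerance=D("1"))
mismatches = tie_out({"LP1": D("500"), "LP2": D("300")}, {"LP1": D("500"), "LP2": D("310")})
```

With this data, the check reports a 50.00 price break on BBB, a 990 position in CCC that the administrator does not hold, and a statement mismatch for LP2. Keeping the arithmetic in code leaves the agents to explain the breaks rather than compute them.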

Recalculating fees, carry, and waterfalls

Once the side-letter and limited partnership agreement (LPA) terms are in a structured table, code recomputes management fees, incentive fees, and carry from the fund documents, investor by investor. Claude then explains any differences from the administrator’s figures.
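
As a rough illustration of that recalculation, the sketch below lets side-letter terms override default LPA terms, then computes a management fee and a four-tier waterfall for each investor. It assumes a fee on committed capital, a simple (non-compounding) preferred return, and a 100% general partner catch-up. The rates, field names, and investors are hypothetical, and real LPAs vary on each of these points.

```python
from decimal import Decimal as D, ROUND_HALF_UP

CENT = D("0.01")

# Hypothetical terms table: LPA defaults plus per-investor side-letter overrides.
LPA_TERMS = {"mgmt_fee": D("0.02"), "carry": D("0.20"), "pref": D("0.08")}
SIDE_LETTERS = {"LP2": {"mgmt_fee": D("0.015"), "carry": D("0.15")}}


def terms_for(investor):
    """Side-letter values take precedence over the LPA defaults."""
    return {**LPA_TERMS, **SIDE_LETTERS.get(investor, {})}


def management_fee(investor, commitment, year_fraction):
    """Assumption: the fee is charged on committed capital."""
    fee = commitment * terms_for(investor)["mgmt_fee"] * year_fraction
    return fee.quantize(CENT, rounding=ROUND_HALF_UP)


def waterfall(investor, proceeds, contributed, years):
    """Split proceeds into (investor share, carry)."""
    t = terms_for(investor)
    # Tier 1: return contributed capital to the investor.
    remaining = proceeds - min(proceeds, contributed)
    # Tier 2: preferred return to the investor (assumption: simple interest).
    pref = min(remaining, contributed * t["pref"] * years)
    remaining -= pref
    # Tier 3: 100% catch-up (assumption) until carry is its share of profit so far.
    catch_up = min(remaining, pref * t["carry"] / (1 - t["carry"]))
    remaining -= catch_up
    # Tier 4: split what is left at the carry rate.
    carry = (catch_up + remaining * t["carry"]).quantize(CENT, rounding=ROUND_HALF_UP)
    return proceeds - carry, carry


# Hypothetical investors with identical cash flows but different terms.
for lp in ("LP1", "LP2"):
    fee = management_fee(lp, D("1000000"), D("0.25"))
    _, carry = waterfall(lp, D("1500000"), D("1000000"), years=2)
    print(lp, fee, carry)
# LP1 5000.00 100000.00
# LP2 3750.00 75000.00
```

Once the catch-up completes, carry equals the carry rate times total profit (20% and 15% of 500,000 here), which gives a quick check before comparing with the administrator’s figures.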

Tracking margin and cash, and supporting regulatory filings

In treasury, Claude explains day-over-day margin moves, compares financing terms across brokers, tracks balances across banks, brokers, and wallets, and drafts the daily cash note. For regulatory filings, such as Form PF and Form ADV in the US or Annex IV reports under the Alternative Investment Fund Managers Directive (AIFMD) in the UK and EU, agents assemble the data and draft a comparison with the prior filing for the preparer to review.
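
Both the margin explanation and the prior-filing comparison start from a period-over-period difference. A minimal sketch follows, assuming each period is a table of line item to amount and that a relative move above a chosen threshold needs review. The function name, status labels, 10% threshold, and broker figures are hypothetical.

```python
from decimal import Decimal as D


def compare_periods(prior, current, threshold):
    """Return (item, change, status) rows, largest absolute change first.

    Assumption: both inputs map a line item to an amount in one currency.
    """
    rows = []
    for item in sorted(prior.keys() | current.keys()):
        old, new = prior.get(item), current.get(item)
        if old is None:
            rows.append((item, new, "new"))
        elif new is None:
            rows.append((item, -old, "dropped"))
        else:
            change = new - old
            # A move away from zero has no percentage, so always flag it.
            flagged = change != 0 if old == 0 else abs(change / old) > threshold
            rows.append((item, change, "review" if flagged else "ok"))
    return sorted(rows, key=lambda row: abs(row[1]), reverse=True)


# Hypothetical margin requirements by broker.
yesterday = {"Broker A": D("4000000"), "Broker B": D("2500000")}
today = {"Broker A": D("4600000"), "Broker B": D("2450000"), "Broker C": D("300000")}
rows = compare_periods(yesterday, today, threshold=D("0.10"))
for item, change, status in rows:
    print(item, change, status)
# Broker A 600000 review
# Broker C 300000 new
# Broker B -50000 ok
```

The same function could take the line items of two filings as input. Sorting by size puts the moves most likely to need an explanation at the top of the cash note or the preparer’s comparison.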

Outcome: The close takes less time, and the team can run shadow calculations every period. Auditors can trace each figure to its source.