3 min read

Back office: Investor relations

Investor relations and fundraising teams work with Claude to draft due-diligence questionnaire responses and investor letters, prepare for meetings, and produce materials such as decks and factsheets.

Main use cases

Drafting questionnaires from a governed answer bank

Claude drafts answers to due-diligence questionnaires and requests for proposal directly in the allocator’s template, drawing on approved language and prior responses and citing a source for each answer. It routes any question without an approved answer to subject-matter experts. Claude handles questions about the firm’s own AI governance the same way.
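
The draft-or-route decision can be pictured with a minimal sketch. It is an illustration rather than a description of how Claude works: the names, the sample entries, the 0.8 threshold, and the use of plain string similarity to match questions are all assumptions.

```python
from dataclasses import dataclass
from difflib import SequenceMatcher


@dataclass(frozen=True)
class ApprovedAnswer:
    """Hypothetical entry in a governed answer bank."""
    question: str
    text: str
    source: str


def similarity(a, b):
    # Assumption: character-level similarity stands in for real question matching.
    return SequenceMatcher(None, a.lower(), b.lower()).ratio()


def draft_responses(questions, bank, threshold=0.8):
    """Return (drafted answers with sources, questions routed to experts)."""
    drafted, routed = [], []
    for question in questions:
        best = max(bank, key=lambda e: similarity(question, e.question), default=None)
        if best is not None and similarity(question, best.question) >= threshold:
            # Approved text is reused as-is and always carries its source.
            drafted.append({"question": question, "answer": best.text, "source": best.source})
        else:
            # No approved answer is close enough, so an expert must respond.
            routed.append(question)
    return drafted, routed


# Hypothetical sample data.
bank = [
    ApprovedAnswer(
        "Describe your valuation policy.",
        "Approved valuation language goes here.",
        "Valuation policy document",
    )
]
drafted, routed = draft_responses(
    ["Please describe your valuation policy.", "Who approves new AI tools?"], bank
)
```

In this sketch, a question with no close match never receives an improvised answer; it goes to the expert queue instead.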

Drafting investor letters and quarterly commentary

Claude drafts investor letters from the performance, attribution, portfolio-company updates, and portfolio managers’ notes in the reporting pack. It then follows a Marketing Rule skill to run a first-pass check on the draft.
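
A first-pass check of this kind might flag passages for a reviewer, as in the minimal sketch here. It assumes the rule in question is the SEC Marketing Rule, which restricts showing gross performance without net performance. The two checks, the phrase list, and the function name are hypothetical and far simpler than a real skill would be.

```python
import re

# Hypothetical list of promissory phrases a reviewer would want to see.
PROMISSORY = re.compile(r"\b(guaranteed?|risk-free|will outperform)\b", re.IGNORECASE)


def first_pass_flags(paragraphs):
    """Return (paragraph number, reason) pairs for human review."""
    flags = []
    for number, text in enumerate(paragraphs, start=1):
        lower = text.lower()
        # Assumption: gross and net figures should appear in the same paragraph.
        if re.search(r"\bgross\b", lower) and not re.search(r"\bnet\b", lower):
            flags.append((number, "gross performance without net"))
        for match in PROMISSORY.finditer(text):
            flags.append((number, f"promissory wording: {match.group(0)}"))
    return flags


# Hypothetical draft text.
draft = [
    "The fund's gross return improved this quarter.",
    "Gross and net returns appear in the table.",
    "We believe the strategy will outperform its benchmark.",
]
flags = first_pass_flags(draft)
```

The function only raises flags and leaves the text unchanged, which matches the role of a first pass.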

Building decks and factsheets

Claude Design (beta) builds factsheets and one-pagers on the firm’s design system, and Claude Slides (beta) drafts pitchbooks and annual-meeting decks. Output from both tools can be exported to PowerPoint or PDF. Claude can also refresh slides in the existing template directly from the Excel pack.

Preparing for meetings and handling investor requests

Before an allocator meeting, an agent compiles the relationship history, recent communications, and likely questions. Afterward, it logs the notes and follow-ups in the CRM. When investors request exposure cuts, look-through data, or capital-account reports, Claude prepares them in the investor’s template using data from the firm’s systems of record.
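
The arithmetic behind a look-through exposure cut can be shown with a minimal sketch. It assumes each investor shares pro rata in every position of a fund and ignores leverage, cash, and fees; the field names, fund names, and figures are hypothetical.

```python
from collections import defaultdict
from decimal import Decimal


def look_through(balances, holdings, dimension):
    """Spread an investor's fund balances across one holding attribute."""
    exposure = defaultdict(Decimal)
    for fund, balance in balances.items():
        positions = holdings[fund]
        total = sum(p["value"] for p in positions)
        for p in positions:
            # Assumption: the investor owns a pro rata slice of each position.
            exposure[p[dimension]] += balance * p["value"] / total
    return dict(exposure)


# Hypothetical inputs standing in for data from systems of record.
balances = {"Fund A": Decimal("100"), "Fund B": Decimal("50")}
holdings = {
    "Fund A": [
        {"sector": "Technology", "value": Decimal("600")},
        {"sector": "Healthcare", "value": Decimal("400")},
    ],
    "Fund B": [
        {"sector": "Technology", "value": Decimal("200")},
        {"sector": "Energy", "value": Decimal("800")},
    ],
}
by_sector = look_through(balances, holdings, "sector")
```

With these inputs, Technology exposure is 60 from Fund A plus 10 from Fund B, and the sector totals sum to the investor’s combined balance of 150, a useful reconciliation check before a report goes out.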

Outcome: Questionnaires and data requests go out sooner, in consistent, sourced language. Teams produce decks and factsheets in-house.