3 min read

Front office: Portfolio management and deals

Portfolio managers, and the deal partners who lead transactions at private-markets firms, use Claude as a chief of staff for the book or the portfolio. Claude ranks the morning’s news by exposure, answers questions about positions and portfolio companies, and runs scenarios in the analyst’s model, so sizing and pricing decisions rest on the team’s own numbers.

Main use cases

Generating a morning brief, ranked by exposure

A scheduled task runs overnight and compiles the updates that affect the book: news, broker commentary, pre-market moves, portfolio-company updates, and model changes. It ranks them by position size and size of move, then sends a one-page brief before the day starts to the team’s preferred channel, such as email, Slack, or a dashboard.
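
One plausible way to combine position size and move is to multiply them into an estimated impact on the book. This is a minimal sketch under that assumption, not a description of how Claude scores items. The names `Update` and `rank_updates`, the tickers, and the numbers are all hypothetical.

```python
from dataclasses import dataclass


@dataclass(frozen=True)
class Update:
    """Hypothetical record for one overnight item."""
    ticker: str
    headline: str
    move_pct: float  # pre-market move in percent; negative means down


def rank_updates(
    updates: list[Update], weights_pct: dict[str, float], limit: int = 10
) -> list[tuple[float, Update]]:
    """Rank updates by absolute estimated impact on the book, largest first."""
    scored = []
    for update in updates:
        weight = weights_pct.get(update.ticker)
        if weight is None:
            continue  # not held, so it stays out of the brief
        # Assumed score: weight (%) times move (%) gives basis points of NAV.
        scored.append((weight * update.move_pct, update))
    scored.sort(key=lambda pair: abs(pair[0]), reverse=True)
    return scored[:limit]


# Hypothetical book; a negative weight is a short position.
weights = {"AAA": 4.0, "BBB": -2.0, "CCC": 0.5}
overnight = [
    Update("AAA", "Broker downgrade", -1.5),
    Update("BBB", "Guidance raised", 4.0),
    Update("CCC", "Profit warning", -9.0),
    Update("DDD", "Unrelated news", 12.0),
]

for impact_bp, item in rank_updates(overnight, weights):
    print(f"{impact_bp:+.1f} bp  {item.ticker}  {item.headline}")
```

With these inputs, the 4% rally in the short position ranks first at -8.0 basis points, ahead of the 9% drop in a much smaller holding at -4.5. Items with no price move, such as private portfolio-company updates, would need a different score.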

Answering questions about positions and portfolio companies

In Claude Enterprise, portfolio managers and deal partners can ask questions in plain English, such as “What’s my beta-adjusted net in European cyclicals?” or “Which portfolio companies are behind plan this quarter?” Working inside a project scoped to that team, Claude answers with context pulled through connectors from the firm’s position, portfolio, and risk systems.
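
The beta-adjusted net question reduces to a small calculation once the positions are in hand. This sketch assumes a common definition: signed market value times beta, summed over the matching positions and divided by net asset value (NAV). A firm’s risk system may define it differently. The `Position` fields, the function name, and the figures are hypothetical.

```python
from dataclasses import dataclass


@dataclass(frozen=True)
class Position:
    """Hypothetical row from a position system."""
    ticker: str
    region: str
    style: str
    market_value: float  # signed: longs positive, shorts negative
    beta: float


def beta_adjusted_net(
    positions: list[Position], nav: float, region: str, style: str
) -> float:
    """Assumed definition: sum of (market value * beta) in the bucket, over NAV."""
    exposure = sum(
        p.market_value * p.beta
        for p in positions
        if p.region == region and p.style == style
    )
    return exposure / nav


# Hypothetical book, in millions.
book = [
    Position("AAA", "Europe", "cyclical", 40.0, 1.5),
    Position("BBB", "Europe", "cyclical", -20.0, 1.0),
    Position("CCC", "US", "cyclical", 30.0, 1.2),
    Position("DDD", "Europe", "defensive", 10.0, 0.5),
]

net = beta_adjusted_net(book, nav=500.0, region="Europe", style="cyclical")
print(f"{net:.1%}")  # prints 8.0%
```

The unadjusted net in the same bucket is (40 - 20) / 500 = 4%. The beta-adjusted figure is double that because the long has a higher beta than the short hedging it.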

Running what-if scenarios in the analyst’s model

For a scenario like “gross margin down 200 basis points and the buyback halves” or “exit at 9x in year four,” Claude flexes the drivers in the analyst’s Excel model and lists exactly which cells changed. The team can check the math cell by cell and focus the discussion on whether the assumptions hold.
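
The pattern of flexing drivers, recalculating, and listing what changed can be sketched on a toy model for the gross-margin and buyback scenario. A dictionary stands in for the Excel workbook here. The cell addresses, formulas, and figures are hypothetical, and the model ignores any interest on cash that is not spent on the buyback.

```python
import math

# Hypothetical input cells standing in for the analyst's drivers.
BASE_INPUTS = {
    "B2": 1000.0,  # revenue
    "B3": 0.40,    # gross margin
    "B4": 250.0,   # operating expenses
    "B5": 0.25,    # tax rate
    "B6": 100.0,   # opening share count
    "B7": 200.0,   # buyback spend
    "B8": 20.0,    # average repurchase price
}


def recalculate(inputs: dict[str, float]) -> dict[str, float]:
    """Return every cell: the inputs plus the assumed formula cells."""
    cells = dict(inputs)
    cells["B10"] = cells["B2"] * cells["B3"]                # gross profit
    cells["B11"] = cells["B10"] - cells["B4"]               # operating income
    cells["B12"] = cells["B11"] * (1 - cells["B5"])         # net income
    cells["B13"] = cells["B6"] - cells["B7"] / cells["B8"]  # closing shares
    cells["B14"] = cells["B12"] / cells["B13"]              # EPS on closing shares
    return cells


def changed_cells(
    before: dict[str, float], after: dict[str, float]
) -> dict[str, tuple[float, float]]:
    """Map each cell whose value moved to its (old, new) pair."""
    return {
        ref: (old, after[ref])
        for ref, old in before.items()
        if not math.isclose(old, after[ref])
    }


# Scenario: gross margin down 200 basis points and the buyback halves.
scenario = {
    **BASE_INPUTS,
    "B3": BASE_INPUTS["B3"] - 0.02,
    "B7": BASE_INPUTS["B7"] / 2,
}

diff = changed_cells(recalculate(BASE_INPUTS), recalculate(scenario))
for ref, (old, new) in diff.items():
    print(f"{ref}: {old:.4g} -> {new:.4g}")
```

In this toy model, two edited inputs change five formula cells, and earnings per share falls from 1.25 to about 1.03. Listing inputs and downstream cells together lets a reviewer trace each result back to the assumption that drove it.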

Checking diligence files for completeness

Before an idea or a deal reaches committee, Claude checks the associate’s diligence file against the firm’s checklist and past deals, then lists what’s missing, thin, or unsupported. The partner’s review starts from that list.
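
This sketch shows the shape such a gap list might take. It swaps in crude stand-ins for judgment: a word-count floor for “thin” and an empty source list for “unsupported.” Both rules, the checklist items, and the names `Section` and `find_gaps` are hypothetical, and the comparison with past deals is left out.

```python
from dataclasses import dataclass


@dataclass(frozen=True)
class Section:
    """Hypothetical section of a diligence file."""
    text: str
    sources: tuple[str, ...] = ()


def find_gaps(
    checklist: dict[str, int], diligence: dict[str, Section]
) -> dict[str, list[str]]:
    """Sort checklist items into missing, thin, and unsupported lists."""
    gaps: dict[str, list[str]] = {"missing": [], "thin": [], "unsupported": []}
    for item, min_words in checklist.items():
        section = diligence.get(item)
        if section is None or not section.text.strip():
            gaps["missing"].append(item)
            continue
        # Assumed proxy for "thin": fewer words than the checklist's floor.
        if len(section.text.split()) < min_words:
            gaps["thin"].append(item)
        # Assumed proxy for "unsupported": no sources attached.
        if not section.sources:
            gaps["unsupported"].append(item)
    return gaps


# Hypothetical checklist: item name mapped to a minimum word count.
checklist = {"Market size": 5, "Customer concentration": 5, "Litigation": 5}
diligence = {
    "Market size": Section("The market is large and still growing"),
    "Customer concentration": Section("Low", sources=("data room export",)),
}

print(find_gaps(checklist, diligence))
```

An item can land in both “thin” and “unsupported,” because the two problems call for different follow-up: more analysis in one case, evidence in the other.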

Creating dashboards on demand

Portfolio managers ask Claude for interactive dashboards built on the firm’s connected data, such as cross-asset moves around an event or a roll-up of portfolio-company metrics.
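
Behind a roll-up view sits a simple aggregation. This minimal sketch covers only that data step, not the interactive display, and assumes quarterly revenue against plan, grouped by fund. The row layout, the `roll_up` function, and the figures are hypothetical.

```python
def roll_up(rows: list[dict]) -> dict[str, dict]:
    """Total actual and planned revenue per fund and flag companies behind plan."""
    funds: dict[str, dict] = {}
    for row in rows:
        fund = funds.setdefault(
            row["fund"], {"actual": 0.0, "plan": 0.0, "behind": []}
        )
        fund["actual"] += row["actual"]
        fund["plan"] += row["plan"]
        if row["actual"] < row["plan"]:
            fund["behind"].append(row["company"])
    for fund in funds.values():
        # Variance is computed on fund totals, not averaged across companies.
        fund["variance"] = fund["actual"] / fund["plan"] - 1
    return funds


# Hypothetical quarterly revenue, in millions.
metrics = [
    {"fund": "Fund I", "company": "Co A", "actual": 95.0, "plan": 100.0},
    {"fund": "Fund I", "company": "Co B", "actual": 55.0, "plan": 50.0},
    {"fund": "Fund II", "company": "Co C", "actual": 72.0, "plan": 80.0},
]

for name, summary in roll_up(metrics).items():
    print(f"{name}: {summary['variance']:+.1%}, behind plan: {summary['behind']}")
```

Here Fund I is exactly on plan in total while one of its companies is behind, which is why the sketch keeps the company-level list next to the fund total.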

Outcome: Portfolio managers and deal partners spend the first hour of the day on the brief’s top-ranked positions and companies, and Claude answers scenario questions in the analyst’s model.