Front office: Quantitative research

Quantitative research is a natural fit for Claude Code because most of a researcher’s work is writing and running code, the data is structured, and the feedback loop is a backtest on historical data. Researchers use Claude Code with internal libraries and backtesters, hand it papers to replicate, and increasingly run fleets of agents that generate, implement, and score signals.

Main use cases

Exploring and backtesting signals in the firm’s data and tools

Claude Code runs inside the research codebase with a standing brief that describes the data catalog, the backtester, and the coding conventions. At the start of a session, Claude checks a new dataset for gaps, survivorship bias, and point-in-time integrity (each value is used only after the date it became known). Then it explores feature-engineering ideas, codes the signal, writes the data-quality checks, runs the backtest, and reports Sharpe ratio, drawdown, and turnover in the tear sheet. Researchers often run several sessions in parallel, asking Claude Code for both quick answers and long, careful analyses.
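
To make two of these steps concrete, here is a minimal sketch of a point-in-time check and the three tear-sheet metrics. The names (Record, lookahead_violations, tear_sheet), the 252 periods per year, the zero risk-free rate, and the one-way turnover definition are all assumptions for illustration; a firm’s backtester will have its own conventions.

```python
import math
from dataclasses import dataclass
from datetime import date
from statistics import mean, stdev


@dataclass(frozen=True)
class Record:
    """Hypothetical data row: when a value was used and when it became known."""
    ticker: str
    used_on: date
    available_on: date


def lookahead_violations(records: list[Record]) -> list[Record]:
    """Return rows that were used before they became available."""
    return [r for r in records if r.available_on > r.used_on]


def tear_sheet(weights: list[list[float]], returns: list[list[float]],
               periods_per_year: int = 252) -> dict[str, float]:
    """Assumes weights[t] is fixed before returns[t] is realized."""
    pnl = [sum(w * r for w, r in zip(wt, rt))
           for wt, rt in zip(weights, returns)]

    # Annualized Sharpe ratio (assumption: risk-free rate of zero).
    sharpe = mean(pnl) / stdev(pnl) * math.sqrt(periods_per_year)

    # Largest fractional drop from a running peak of compounded equity.
    equity, peak, max_drawdown = 1.0, 1.0, 0.0
    for period_return in pnl:
        equity *= 1.0 + period_return
        peak = max(peak, equity)
        max_drawdown = max(max_drawdown, 1.0 - equity / peak)

    # Average one-way turnover (assumption: price drift in weights is ignored).
    turnover = mean(0.5 * sum(abs(b - a) for a, b in zip(prev, curr))
                    for prev, curr in zip(weights, weights[1:]))

    return {"sharpe": sharpe, "max_drawdown": max_drawdown, "turnover": turnover}


# Synthetic two-asset example: hold asset 1 for two periods, then switch.
sheet = tear_sheet(weights=[[1.0, 0.0], [1.0, 0.0], [0.0, 1.0]],
                   returns=[[0.10, 0.0], [-0.05, 0.0], [0.0, 0.02]])
print(sheet)
```

The look-ahead check belongs before the backtest, because a leaked value inflates the metrics without raising an error.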

Replicating papers on internal data

When researchers give Claude Code a paper as a PDF, it reconstructs the methodology on internal data, tries to reproduce the result, runs out-of-sample and robustness checks, and writes a verdict, with the code ready for review. Researchers used to put off replication until they had time for it; with Claude Code, they receive a first pass the same day they hand over the paper.
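
One simple form of out-of-sample check splits the replicated strategy’s returns at the end of the paper’s sample period and tests each side separately. The sketch below is one possible version: the function names, the verdict labels, and the t-statistic threshold of 2 are assumptions, and it treats returns as independent with a positive predicted sign.

```python
import math
from datetime import date, timedelta
from statistics import mean, stdev


def t_stat(returns: list[float]) -> float:
    """t-statistic of the mean return (assumption: independent returns)."""
    return mean(returns) / (stdev(returns) / math.sqrt(len(returns)))


def replication_verdict(series: list[tuple[date, float]], sample_end: date,
                        threshold: float = 2.0) -> str:
    """Hypothetical verdict rule; the threshold is an illustrative choice."""
    in_sample = [r for day, r in series if day <= sample_end]
    out_of_sample = [r for day, r in series if day > sample_end]
    if t_stat(in_sample) < threshold:
        return "not reproduced"
    if t_stat(out_of_sample) < threshold:
        return "reproduced in sample only"
    return "reproduced out of sample"


# Synthetic returns: positive during the sample period, zero mean afterward.
start = date(2000, 1, 1)
returns = [0.02, 0.01] * 10 + [0.01, -0.01] * 10
series = [(start + timedelta(days=i), r) for i, r in enumerate(returns)]
verdict = replication_verdict(series, sample_end=start + timedelta(days=19))
print(verdict)  # prints "reproduced in sample only"
```

Keeping the two tests separate distinguishes a failed reconstruction from an effect that does not persist beyond the paper’s sample.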

Running the research loop with agents

A planner agent proposes hypotheses, and researcher agents write and test signal code in isolated copies of the codebase. An evaluator agent scores each signal against the firm’s criteria, using multiple-testing controls and a holdout set that the agents can’t access. The researchers review the scored signals and decide which to pursue.
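
The scoring step might look like the sketch below. It uses the Benjamini-Hochberg procedure as one example of a multiple-testing control, then runs only the surviving signals on the holdout set. The choice of procedure, the 5% false discovery rate, the normal approximation for p-values, and all names are assumptions; each signal is modeled as a function from a dataset to strategy returns.

```python
import math
from collections.abc import Callable
from statistics import NormalDist, mean, stdev

# Hypothetical interface: a signal maps a dataset to per-period strategy returns.
Signal = Callable[[list[float]], list[float]]


def one_sided_p(returns: list[float]) -> float:
    """p-value for mean return > 0 (assumption: normal approximation)."""
    t = mean(returns) / (stdev(returns) / math.sqrt(len(returns)))
    return 1.0 - NormalDist().cdf(t)


def benjamini_hochberg(p_values: dict[str, float], q: float) -> set[str]:
    """Keep the k smallest p-values, for the largest k with p_(k) <= q * k / m."""
    ranked = sorted(p_values.items(), key=lambda item: item[1])
    m, cutoff = len(ranked), 0
    for k, (_, p) in enumerate(ranked, start=1):
        if p <= q * k / m:
            cutoff = k
    return {name for name, _ in ranked[:cutoff]}


def evaluate(signals: dict[str, Signal], development: list[float],
             holdout: list[float], q: float = 0.05) -> dict[str, float]:
    """Return the mean holdout return of each signal that passes the screen."""
    p_values = {name: one_sided_p(s(development)) for name, s in signals.items()}
    survivors = benjamini_hochberg(p_values, q)
    return {name: mean(signals[name](holdout)) for name in sorted(survivors)}


# Synthetic data and two toy signals: always long and always short.
scores = evaluate(
    signals={"long": lambda data: list(data),
             "short": lambda data: [-x for x in data]},
    development=[0.02, 0.01] * 10,
    holdout=[0.01, 0.0] * 10,
)
print(scores)
```

Passing the holdout as an argument shows only the order of operations. Keeping it out of the agents’ reach takes access controls outside this code, such as separate storage and credentials.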

Querying an analyst assistant in plain English

Some firms have built in-house analyst assistants on Claude. Analysts ask questions in plain English, and the assistant writes the Python, builds the charts, and iterates on the analysis. Systematic managers pair the assistant with batch pipelines that turn their archives of filings, transcripts, and news into features.
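
A rough sketch of such a batch pipeline follows. The extract argument stands in for a model call that returns JSON; it is not a real API. The sentiment field, its range of -1 to 1, the one-day availability lag, and all names are assumptions for illustration.

```python
import json
from collections.abc import Callable
from dataclasses import dataclass
from datetime import date, timedelta


@dataclass(frozen=True)
class Document:
    """Hypothetical archive entry: a filing, transcript, or news item."""
    ticker: str
    published: date
    text: str


def build_features(docs: list[Document], extract: Callable[[str], str]
                   ) -> tuple[list[dict], list[Document]]:
    """Return validated feature rows and the documents that failed validation."""
    rows, rejected = [], []
    for doc in docs:
        try:
            score = float(json.loads(extract(doc.text))["sentiment"])
        except (ValueError, KeyError, TypeError):
            rejected.append(doc)  # Malformed JSON, missing field, or non-number.
            continue
        if not -1.0 <= score <= 1.0:
            rejected.append(doc)  # Outside the assumed range.
            continue
        rows.append({
            "ticker": doc.ticker,
            # Assumption: a feature is usable one day after publication.
            "available_on": doc.published + timedelta(days=1),
            "sentiment": score,
        })
    return rows, rejected


def stub_extract(text: str) -> str:
    """Hypothetical stand-in for a model call."""
    if "raised guidance" in text:
        return json.dumps({"sentiment": 0.8})
    return "no structured answer"


docs = [Document("AAA", date(2024, 3, 1), "Management raised guidance."),
        Document("BBB", date(2024, 3, 1), "Routine filing.")]
rows, rejected = build_features(docs, stub_extract)
print(rows, rejected)
```

Returning the rejected documents instead of dropping them keeps gaps in the feature visible, and the availability date keeps the feature point-in-time when it enters a backtest.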

Outcome: Researchers spend more of their time judging which ideas deserve capital, because Claude handles more of the data exploration, feature engineering, and testing. Every trial is logged, so the reported statistics are adjusted for the number of tests run.
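
A small sketch shows why the trial count matters. It uses the Šidák correction, one of several possible adjustments, which assumes the trials are independent. The TrialLog class and its methods are hypothetical.

```python
class TrialLog:
    """Hypothetical log that records every trial, including the failures."""

    def __init__(self) -> None:
        self._trials: list[tuple[str, float]] = []

    def record(self, name: str, p_value: float) -> None:
        self._trials.append((name, p_value))

    def best_adjusted(self) -> tuple[str, float]:
        """Best trial with its Sidak-adjusted p-value: 1 - (1 - p) ** n.

        Assumption: the n logged trials are independent.
        """
        name, p = min(self._trials, key=lambda trial: trial[1])
        return name, 1.0 - (1.0 - p) ** len(self._trials)


# Synthetic log: one trial at p = 0.05 among 20 trials in total.
log = TrialLog()
log.record("winner", 0.05)
for i in range(19):
    log.record(f"discarded_{i}", 0.5)

name, adjusted_p = log.best_adjusted()
print(name, round(adjusted_p, 2))  # prints "winner 0.64"
```

With 20 independent tests of signals that have no real effect, the chance of at least one p-value at or below 0.05 is about 64%, so a result that looks significant alone is unremarkable once the discarded trials are counted.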