3 min read

Front office: Research and diligence

Analysts and deal teams use Claude as the first reader of the material in their coverage universe: filings, transcripts, broker notes, expert calls, data rooms, and the firm’s own research history. Claude can update models, pull the data it needs through connectors, and run scheduled tasks overnight.

Main use cases

Updating and building models in Excel

Analysts can ask Claude to roll a coverage model forward from the 10-Q, rebuild a broker’s hard-coded sheet as live formulas, or add a sensitivity tab. Deal teams can ask for leveraged-buyout models, credit models, or cap tables, built from confidential information memorandums (CIMs) and data rooms. Claude edits workbooks directly and cites the cells behind each answer.
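
To show what “live formulas” means for a sensitivity tab, here is a minimal sketch that generates the formulas for a two-way table of implied share price. It assumes a simple EV/EBITDA valuation and a hypothetical sheet named Model with EBITDA in B2, net debt in B3, and share count in B4. The function name and inputs are illustrative and do not describe how Claude edits workbooks.

```python
from string import ascii_uppercase


def sensitivity_formulas(multiples, ebitda_changes):
    """Map cell addresses to values or formulas (hypothetical helper)."""
    if len(multiples) > 25:
        raise ValueError("this sketch only supports columns B through Z")

    cells = {}
    columns = ascii_uppercase[1 : len(multiples) + 1]

    # Row 1 holds the EV/EBITDA multiples, starting in column B.
    for col, multiple in zip(columns, multiples):
        cells[f"{col}1"] = multiple

    # Column A holds the percentage change applied to EBITDA.
    for row, change in enumerate(ebitda_changes, start=2):
        cells[f"A{row}"] = change
        for col in columns:
            # Assumed layout: Model!B2 EBITDA, B3 net debt, B4 share count.
            # Price = (EBITDA * (1 + change) * multiple - net debt) / shares
            cells[f"{col}{row}"] = (
                f"=(Model!$B$2*(1+$A{row})*{col}$1-Model!$B$3)/Model!$B$4"
            )
    return cells


# Placeholder scenario axes, not real estimates.
tab = sensitivity_formulas([8, 9, 10], [-0.05, 0.0, 0.05])
print(tab["C3"])  # =(Model!$B$2*(1+$A3)*C$1-Model!$B$3)/Model!$B$4
```

Because each cell points back to the model instead of storing a number, the table recalculates when the model rolls forward, and every output can be traced to the cells behind it.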

Processing events overnight

On earnings night, a scheduled agent reads the release, transcript, and filings through connectors. It compares the results with consensus and with the team’s model, updates the model, and drafts a first-take note, so the analyst starts the day with a marked-up model and a note to edit. Anthropic’s financial services plugins are a starting point for these steps.
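
The comparison step might look something like the sketch below, which measures each reported figure against consensus and the team’s model and produces lines for a draft note. The function name, the 1% “in line” tolerance, and all figures are assumptions for illustration; none of it is taken from the plugins.

```python
def first_take(reported, consensus, model, tolerance=0.01):
    """Return one draft line per reported metric (hypothetical helper)."""
    lines = []
    for metric, actual in reported.items():
        parts = []
        for label, estimates in (("consensus", consensus), ("model", model)):
            estimate = estimates.get(metric)
            if not estimate:
                # Missing or zero: a percentage gap cannot be computed.
                parts.append(f"no usable {label} estimate")
                continue
            # abs() keeps the sign meaningful when the estimate is negative.
            gap = (actual - estimate) / abs(estimate)
            if abs(gap) <= tolerance:  # assumed threshold for "in line"
                verdict = "in line with"
            else:
                verdict = "above" if gap > 0 else "below"
            parts.append(f"{verdict} {label} ({gap:+.1%})")
        lines.append(f"{metric}: " + "; ".join(parts))
    return lines


# Placeholder numbers, not real company data.
note = first_take(
    reported={"revenue": 105.0, "eps": 1.90},
    consensus={"revenue": 100.0, "eps": 2.00},
    model={"revenue": 104.5},
)
print("\n".join(note))
# revenue: above consensus (+5.0%); in line with model (+0.5%)
# eps: below consensus (-5.0%); no usable model estimate
```

The sketch says “above” and “below” instead of “beat” and “miss” because a higher number is not always better, as with costs. That judgment stays with the analyst who edits the note.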

Researching the team’s archives

Because Claude Enterprise connects to internal document search, vendor data, and the research management system, teams get answers that cite multiple sources. When a connector requires each person to sign in, it uses that person’s existing permissions, so Claude reaches only the documents that person can already access. Private-markets teams ask Claude to get them up to speed on a new investment and to track portfolio performance.
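
A toy model can make the permission rule concrete: the same query returns different citations depending on who asks. This sketch assumes simple group-based access and keyword matching, and every name in it is hypothetical. It illustrates the effect, not how the connectors are built.

```python
from dataclasses import dataclass


@dataclass(frozen=True)
class Document:
    source: str                # which system the document came from
    doc_id: str
    text: str
    allowed_groups: frozenset  # assumption: access is granted by group


def search_as(user_groups, query, documents):
    """Return citations for matching documents this user may read."""
    # Filter on permissions first, so restricted text is never searched.
    visible = (d for d in documents if d.allowed_groups & user_groups)
    needle = query.lower()
    return [f"{d.source}:{d.doc_id}" for d in visible if needle in d.text.lower()]


# Placeholder archive with one shared and one restricted document.
archive = [
    Document("research", "note-1", "Margin outlook",
             frozenset({"analysts", "deal-team"})),
    Document("data-room", "cim-1", "Margin bridge",
             frozenset({"deal-team"})),
]

print(search_as({"analysts"}, "margin", archive))   # ['research:note-1']
print(search_as({"deal-team"}, "margin", archive))  # ['research:note-1', 'data-room:cim-1']
```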

Conducting deep research, diligence, and red-teaming

For open questions, such as sizing a market or assessing a founding team, an agent breaks the question into subquestions, searches independent sources for evidence, and returns a cited report or a diligence checklist with findings. Before a pitch or an investment-committee meeting, Claude can follow a red-team skill to argue the bear case against the team’s own thesis.
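
One way to picture the path from subquestions to a cited checklist is the sketch below. It assumes the subquestions have already been written, treats distinct publishers as a rough proxy for independent sources, and uses a stub in place of real search. The names and the two-publisher threshold are hypothetical.

```python
from dataclasses import dataclass


@dataclass(frozen=True)
class Evidence:
    publisher: str  # assumed proxy for source independence
    citation: str
    finding: str


def diligence_checklist(subquestions, search, min_publishers=2):
    """Collect cited findings per subquestion (hypothetical helper)."""
    checklist = []
    for question in subquestions:
        evidence = search(question)
        # Two documents from the same publisher count as one source.
        publishers = {item.publisher for item in evidence}
        enough = len(publishers) >= min_publishers
        checklist.append({
            "question": question,
            "status": "multi-source" if enough else "needs more sources",
            "findings": [f"{e.finding} [{e.citation}]" for e in evidence],
        })
    return checklist


# Stub index standing in for a real search tool; contents are placeholders.
stub_index = {
    "How many buyers are there?": [
        Evidence("publisher-a", "doc-1", "finding 1"),
        Evidence("publisher-b", "doc-2", "finding 2"),
    ],
    "What does each buyer spend?": [
        Evidence("publisher-a", "doc-3", "finding 3"),
        Evidence("publisher-a", "doc-4", "finding 4"),
    ],
}

checklist = diligence_checklist(stub_index, lambda q: stub_index.get(q, []))
for item in checklist:
    print(item["question"], "->", item["status"])
# How many buyers are there? -> multi-source
# What does each buyer spend? -> needs more sources
```

The status counts sources only. It does not check whether they agree, so conflicting findings still need a reviewer’s attention.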

Outcome: Analysts and deal teams can cover more names and deals. After an earnings release or another company event, Claude updates the model and drafts a first-take note for the analyst to review before the market opens. Analysts can also search the team’s past notes and models.