Front office: Trading and execution

On the desk, traders run their standard analyses through skills in a sandbox, agents with read-only access investigate execution anomalies, and parsers turn dealer chatter into structured data.

Main use cases

Running trader analyses in a sandbox

Traders use Claude Code or a lightweight agent app inside a sandbox, equipped with skills for the desk’s standard analyses, such as transaction cost analysis (TCA), markouts, P&L explain, event studies, and venue comparison. Claude produces the notebook and the charts.
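To make one of these analyses concrete, here is a minimal sketch of the kind of markout calculation such a skill might run. A markout compares a fill price with the mid price some time after the fill. The Fill record, the function names, the sign convention, and the sample prices are all assumptions for illustration, not a particular desk’s methodology.

```python
from bisect import bisect_right
from dataclasses import dataclass


@dataclass(frozen=True)
class Fill:
    # Hypothetical fill record; real schemas carry many more fields.
    ts: float     # seconds since the start of the sample
    side: int     # +1 for a buy, -1 for a sell
    price: float
    qty: float


def mid_at(times, mids, ts):
    """Return the last mid price quoted at or before ts (times must be sorted)."""
    i = bisect_right(times, ts) - 1
    if i < 0:
        raise ValueError("no quote at or before the requested time")
    return mids[i]


def markout_bps(fill, times, mids, horizon):
    """Assumed convention: positive means the mid moved in the trader's favor."""
    later_mid = mid_at(times, mids, fill.ts + horizon)
    return fill.side * (later_mid - fill.price) / fill.price * 10_000


def weighted_markouts(fills, times, mids, horizons):
    """Quantity-weighted average markout, in basis points, for each horizon."""
    total_qty = sum(f.qty for f in fills)
    return {
        h: sum(f.qty * markout_bps(f, times, mids, h) for f in fills) / total_qty
        for h in horizons
    }


# Made-up quotes and fills, for illustration only.
times = [0, 1, 5, 10, 30]
mids = [100.00, 100.02, 100.05, 100.10, 99.90]
fills = [Fill(0, +1, 100.00, 300), Fill(4, -1, 100.00, 100)]

curve = weighted_markouts(fills, times, mids, horizons=[1, 10])
print({h: round(v, 2) for h, v in curve.items()})
```

The lookup takes the last quote at or before each target time, so it never reads a price from after that time. If a horizon runs past the end of the data, this sketch reuses the final quote, a case a production skill would likely flag instead.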

Investigating execution problems

When fills, latencies, or P&L look wrong, an agent with read-only access to logs, tick data, and configuration gathers the evidence and ranks likely causes. It then proposes a fix as a pull request for an engineer to review.
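The ranking step could work in many ways. One minimal sketch, assuming each candidate cause maps to a single metric the agent can read, scores how far that metric moved during the incident relative to its normal spread. The scoring method (a median and median absolute deviation, or MAD, shift), the metric names, and the samples are assumptions chosen for illustration.

```python
from statistics import median


def robust_shift(baseline, incident):
    """Shift of the incident median, in units of the baseline's scaled MAD."""
    center = median(baseline)
    mad = median([abs(x - center) for x in baseline])
    # 1.4826 makes the MAD comparable to a standard deviation for normal data;
    # the floor avoids dividing by zero when the baseline is constant.
    scale = max(1.4826 * mad, 1e-9)
    return (median(incident) - center) / scale


def rank_causes(evidence):
    """Order candidate causes by absolute shift, largest first."""
    scores = {
        cause: robust_shift(baseline, incident)
        for cause, (baseline, incident) in evidence.items()
    }
    return sorted(scores.items(), key=lambda item: abs(item[1]), reverse=True)


# Hypothetical read-only snapshots: (baseline samples, incident samples).
evidence = {
    "market-data feed lag (ms)": ([5, 6, 5, 7, 6], [7, 8, 7]),
    "venue gateway latency (ms)": ([2.0, 2.1, 1.9, 2.2, 2.0], [8.0, 7.5, 9.1]),
    "risk-check queue depth": ([10, 12, 11, 13, 9], [14, 15, 16]),
}

ranked = rank_causes(evidence)
for cause, score in ranked:
    print(f"{cause}: {score:+.1f}")
```

A large shift shows only that a metric moved during the incident, not that it caused the problem.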

Answering cross-asset questions through market-data connectors

Traders can ask Claude cross-asset questions in plain language. Claude pulls prices through market-data connectors, runs the calculations in code with the pricing tools, and writes up the result for the trader. For example, a fixed-income desk can ask for bond relative value under a rate shock, a digital-asset desk can ask about funding rates and on-chain liquidity, and an event-contract desk can compare pricing across venues.
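For the fixed-income question, a minimal sketch of the rate-shock part might reprice each bond at a shifted yield and compare the moves. It assumes fixed semiannual coupons, valuation on a coupon date (no accrued interest), and a parallel yield shift. The fetch_bonds function is a hypothetical stand-in for a market-data connector, and its bonds and yields are made up.

```python
def fetch_bonds():
    # Hypothetical stub for a market-data connector; values are made up.
    return {
        "BOND_A": {"coupon": 0.040, "years": 2, "ytm": 0.040},
        "BOND_B": {"coupon": 0.045, "years": 10, "ytm": 0.045},
    }


def bond_price(coupon, years, ytm, freq=2, face=100.0):
    """Discount each coupon and the face value at the periodic yield."""
    periods = years * freq
    cash_flow = face * coupon / freq
    rate = ytm / freq
    coupons = sum(cash_flow / (1 + rate) ** k for k in range(1, periods + 1))
    return coupons + face / (1 + rate) ** periods


def shock_report(bonds, shock_bps):
    """Fully reprice each bond after an assumed parallel shift in yield."""
    report = {}
    for name, b in bonds.items():
        base = bond_price(b["coupon"], b["years"], b["ytm"])
        shocked = bond_price(b["coupon"], b["years"], b["ytm"] + shock_bps / 10_000)
        report[name] = {
            "base": base,
            "shocked": shocked,
            "pct_change": (shocked / base - 1) * 100,
        }
    return report


report = shock_report(fetch_bonds(), shock_bps=100)
for name, row in report.items():
    print(f"{name}: {row['base']:.2f} -> {row['shocked']:.2f} ({row['pct_change']:+.2f}%)")
```

Full repricing captures convexity, which a duration-only estimate misses. Keeping the arithmetic in code also lets the trader check every number in the write-up.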

Parsing dealer runs, broker email, and chat into structured quotes

Smaller Claude models parse dealer runs (lists of indicative prices), axes (a dealer’s stated interest in buying or selling a security), chat, and broker emails into structured quotes and market color. These outputs feed research and the desk’s quote history.
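Parsed quotes could be checked before they reach the quote history. The following minimal sketch assumes the model returns JSON for one line of a dealer run, and it omits the model call itself. The Quote fields, the JSON keys, the two checks, and the sample line are hypothetical, and the sketch assumes price-quoted instruments, where the bid should not exceed the ask.

```python
import json
import re
from dataclasses import dataclass
from decimal import Decimal


@dataclass(frozen=True)
class Quote:
    # Hypothetical schema for one parsed quote.
    instrument: str
    bid: Decimal
    ask: Decimal
    size_mm: Decimal   # size in millions
    source_line: str   # original text, kept for audit


def validate_quote(model_json, source_line):
    """Build a Quote, rejecting numbers absent from the source and crossed prices."""
    # Decimal keeps prices exact and treats 98.5 and 98.50 as equal.
    raw = json.loads(model_json, parse_float=Decimal, parse_int=Decimal)
    seen = {Decimal(t) for t in re.findall(r"\d+(?:\.\d+)?", source_line)}
    for key in ("bid", "ask", "size_mm"):
        if raw[key] not in seen:
            raise ValueError(f"{key} does not appear in the source line")
    # Assumption: price quoting. Spread- or yield-quoted runs reverse this order.
    if raw["bid"] > raw["ask"]:
        raise ValueError("crossed quote")
    return Quote(raw["instrument"], raw["bid"], raw["ask"], raw["size_mm"], source_line)


# Made-up dealer line and model output, for illustration only.
line = "ACME 5.25 2030 98.50/98.75 5mm"
model_output = '{"instrument": "ACME 5.25 2030", "bid": 98.5, "ask": 98.75, "size_mm": 5}'

quote = validate_quote(model_output, line)
print(quote.instrument, quote.bid, quote.ask, quote.size_mm)
```

The source check catches numbers the model invented, but not a number placed in the wrong field. It would also reject valid shorthand such as fractional prices or abbreviated offers, so those would need their own normalization first.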

Outcome: Traders get same-day answers to cross-asset questions. When fills or latencies look wrong, agents gather evidence from logs, tick data, and configuration, and rank the likely causes, so engineers can diagnose incidents faster.