How the work is controlled

Access follows existing permissions

When a person signs in to a connector, the connector uses that person's existing permissions, so Claude can reach only what that person can reach. Each agent gets only the access its task needs, set by team and business unit. At multi-manager firms, skills and memory are kept separate for each pod.
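
One way to picture these rules is as a set intersection plus a partition: an agent gets only the permissions that the person holds and the task needs, and memory is keyed by pod. This is a minimal sketch, not how any connector is built. `Person`, `AgentTask`, `PodMemory`, and the string-based permissions are all hypothetical.

```python
from dataclasses import dataclass
from typing import Optional


@dataclass(frozen=True)
class Person:
    """Hypothetical signed-in user with the permissions they already hold."""
    name: str
    pod: str
    permissions: frozenset[str]


@dataclass(frozen=True)
class AgentTask:
    """Hypothetical task definition listing the access it needs."""
    name: str
    required: frozenset[str]


def effective_access(person: Person, task: AgentTask) -> frozenset[str]:
    # The agent gets a permission only if the person has it AND the task needs it.
    return person.permissions & task.required


class PodMemory:
    """Hypothetical store where each pod reads and writes its own partition."""

    def __init__(self) -> None:
        self._by_pod: dict[str, dict[str, str]] = {}

    def write(self, person: Person, key: str, value: str) -> None:
        self._by_pod.setdefault(person.pod, {})[key] = value

    def read(self, person: Person, key: str) -> Optional[str]:
        # The pod comes from the signed-in person, never from a caller argument.
        return self._by_pod.get(person.pod, {}).get(key)
```

Because the result is an intersection, widening a task's requirements never grants anything the person didn't already have.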

Exact calculations run as code

Limit checks, fee calculations, and reconciliations run as deterministic code that can be tested and audited. Claude writes the code and the tests, and explains what the code flags.
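
As a rough illustration, each of the three checks can be a small pure function that returns the same output for the same input. The function names are hypothetical, and the conventions (actual/365 day count, half-even rounding to the cent, a limit expressed as a fraction of net asset value) are assumptions that a firm would replace with its own rules.

```python
from decimal import Decimal, ROUND_HALF_EVEN

CENT = Decimal("0.01")
ZERO = Decimal("0")


def accrued_fee(nav: Decimal, annual_rate: Decimal, days: int) -> Decimal:
    # Assumption: actual/365 day count, rounded half-even to the cent.
    raw = nav * annual_rate * days / Decimal(365)
    return raw.quantize(CENT, rounding=ROUND_HALF_EVEN)


def limit_breaches(
    positions: dict[str, Decimal], nav: Decimal, max_weight: Decimal
) -> list[str]:
    # Assumption: the limit applies to absolute size, so shorts count too.
    cap = max_weight * nav
    return sorted(name for name, value in positions.items() if abs(value) > cap)


def reconcile(
    book: dict[str, Decimal], custodian: dict[str, Decimal], tolerance: Decimal
) -> dict[str, Decimal]:
    """Return book-minus-custodian differences that exceed the tolerance."""
    breaks: dict[str, Decimal] = {}
    for account in sorted(book.keys() | custodian.keys()):
        # An account missing from one side is treated as a zero balance there.
        diff = book.get(account, ZERO) - custodian.get(account, ZERO)
        if abs(diff) > tolerance:
            breaks[account] = diff
    return breaks
```

`Decimal` avoids binary floating-point rounding surprises, and sorting the output keeps runs comparable for an auditor.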

Agents stay out of production paths

Agents that investigate execution problems work with read-only access and stay out of the latency-critical path. Fixes are proposed as pull requests for an engineer to review.
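
A simple way to model this boundary is an allowlist in front of the agent's tools, with a review queue as the only route for changes. The sketch below assumes a hypothetical `ToolGateway` and made-up tool names, and uses an in-memory list as a stand-in for opening a pull request.

```python
from dataclasses import dataclass
from typing import Callable

# Hypothetical tool names; each one is assumed to only read data.
READ_ONLY_TOOLS = frozenset({"read_logs", "query_replica", "read_source"})


@dataclass
class ProposedFix:
    title: str
    diff: str
    status: str = "awaiting_review"


class ToolGateway:
    """Hypothetical layer between an investigating agent and firm systems."""

    def __init__(self, tools: dict[str, Callable[[str], str]]) -> None:
        self._tools = tools
        # Stand-in for the pull request queue an engineer reviews.
        self.review_queue: list[ProposedFix] = []

    def call(self, name: str, argument: str) -> str:
        # Deny by default: anything not on the allowlist is refused.
        if name not in READ_ONLY_TOOLS:
            raise PermissionError(f"{name} is not a read-only tool")
        return self._tools[name](argument)

    def propose_fix(self, title: str, diff: str) -> ProposedFix:
        # The diff is queued for review and is never applied here.
        fix = ProposedFix(title, diff)
        self.review_queue.append(fix)
        return fix
```

An allowlist in application code is only one layer. The credentials behind each tool should be read-only as well.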

A person signs off

Claude doesn't provide investment, legal, tax, or compliance advice, and each firm remains responsible for its decisions and regulatory obligations. A person reviews and approves the work before it goes to a client, gets filed, or is acted on. Evals show when a process is ready for the next stage, and when a new model can take over.
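
The sign-off step can be enforced in code rather than left to habit. In this sketch, `WorkItem` and its methods are hypothetical, and tying the approval to a SHA-256 hash of the content is an assumed design choice, not something the process requires.

```python
import hashlib
from dataclasses import dataclass
from typing import Optional


def _digest(text: str) -> str:
    return hashlib.sha256(text.encode("utf-8")).hexdigest()


@dataclass
class WorkItem:
    """Hypothetical piece of agent output waiting to be sent, filed, or acted on."""
    content: str
    approved_by: Optional[str] = None
    approved_digest: Optional[str] = None

    def approve(self, reviewer: str) -> None:
        # Record who approved, and exactly which version they approved.
        self.approved_by = reviewer
        self.approved_digest = _digest(self.content)

    def release(self) -> str:
        if self.approved_by is None:
            raise PermissionError("no person has approved this work")
        # Any edit after approval changes the hash and blocks release.
        if self.approved_digest != _digest(self.content):
            raise PermissionError("content changed after approval")
        return self.content
```

With this check, what leaves the firm is the same text the reviewer read.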

Everything is recorded

Prompts and responses go to the firm's compliance archive, either through the firm's own cloud logging or through Anthropic's Compliance API (on Enterprise plans). Agents log the reasoning behind what they produce, and Claude Code runs with per-user attribution and sandboxing.
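
For the firm's own logging route, a wrapper that writes one record per call might look like the sketch below. It doesn't use or describe the Compliance API. The `recorded_call` helper, the field names, the JSON-lines format, and the idea that the agent returns a response and its reasoning as a pair are all assumptions.

```python
import json
from datetime import datetime, timezone
from typing import Callable, TextIO

# Assumption: an agent takes a prompt and returns (response, reasoning).
Agent = Callable[[str], tuple[str, str]]


def recorded_call(user: str, prompt: str, agent: Agent, archive: TextIO) -> str:
    """Run the agent and append one JSON line to a hypothetical archive stream."""
    response, reasoning = agent(prompt)
    record = {
        "timestamp": datetime.now(timezone.utc).isoformat(),
        "user": user,  # per-user attribution
        "prompt": prompt,
        "response": response,
        "reasoning": reasoning,
    }
    # Write before returning, so a failed write stops the response from being used.
    archive.write(json.dumps(record, sort_keys=True) + "\n")
    archive.flush()
    return response
```

In practice, `archive` would be whatever stream the firm's logging pipeline forwards to its compliance archive.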

Where to start

Pick one process.

Choose one the team already measures. Reconciliation, the month-end close, and the earnings-night model update are common first choices.

Record the baseline.

Write down how long the work takes today and how often the result is correct.

Build the eval and write the skill.

Build the test set from the team’s real work, and have the people who do the work best write down how they do it.

Connect the systems and name the owners.

Give Claude access to the systems the process touches, and name an owner for the skill, the eval, and the results.

Move up a stage when the evals say so.

Then pick the next process.
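
The baseline, eval, and promotion steps can be sketched as a score compared against what the team recorded at the start. `Baseline`, `run_eval`, and `ready_to_advance` are hypothetical names. Exact-match scoring and the rule "at least as accurate and no slower than the baseline" are assumptions; the owners would set their own scoring and thresholds.

```python
from dataclasses import dataclass
from typing import Callable


@dataclass(frozen=True)
class Baseline:
    """What the team measured before the change."""
    minutes: float   # how long the work takes today
    accuracy: float  # share of results that are correct, from 0 to 1


def run_eval(process: Callable[[str], str], cases: list[tuple[str, str]]) -> float:
    """Score a process on (input, expected) pairs taken from real work."""
    if not cases:
        raise ValueError("the test set is empty")
    # Assumption: a result counts as correct only on an exact match.
    correct = sum(1 for given, expected in cases if process(given) == expected)
    return correct / len(cases)


def ready_to_advance(baseline: Baseline, accuracy: float, minutes: float) -> bool:
    # Assumed rule: at least as accurate and no slower than the baseline.
    return accuracy >= baseline.accuracy and minutes <= baseline.minutes
```

Rerunning the same test set against a new model gives a like-for-like comparison before that model takes over.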