Key implementations by strategy
The team pages that follow apply to every kind of firm. This page covers what is specific to each strategy.

Where to start with Claude depends on where a firm’s people spend their hours. Each kind of firm also runs processes the others don’t.

| STRATEGY | WHERE TO START WITH CLAUDE | DISTINCTIVE PROCESSES |
|---|---|---|
| Fundamental long/short and multi-manager | Coverage models in Excel, overnight earnings work, the portfolio manager’s morning brief. | Skills and memory are kept separate for each pod, so each team’s context stays its own. |
| Quantitative and systematic | Claude Code inside the research codebase. | Agent fleets that propose, implement, and score signals. Papers replicated on internal data. |
| Market making and high-frequency trading | Engineering, incident investigation, post-trade analysis. | Forensics over logs and tick data. Agents stay out of the latency-critical path. |
| Digital assets | Engineering, smart-contract review, exchange-versus-chain reconciliation. | On-chain data treated like any other market data. Unsigned transactions decoded and simulated, so the signers can see what they’re approving. |
| Event contracts | Contract resolution, cross-venue pricing, newsflow. | Reading each contract’s rules and resolution source. |
| Private equity | Data-room reading, the deal model, the investment-committee memo. | Portfolio monitoring across companies, and bringing the firm’s playbook into the portfolio companies. |
| Private credit | Financial spreading, the credit model, the credit memo. | Covenant and borrower monitoring across the book, with each amendment and waiver request read against the original terms. |
| Venture and growth | Sourcing, founder and market diligence, portfolio KPI roll-ups. | Turning sparse, messy company data into a comparable view. |
| Wealth management and financial advisors | Client review prep, portfolio reporting, meeting notes, and follow-ups. | A brief on each household before the meeting, drawn from holdings, the financial plan, and the CRM. |
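
To make one row concrete, the exchange-versus-chain reconciliation listed under digital assets could look roughly like the minimal sketch below. It assumes that both sides have already been reduced to a mapping from transaction hash to amount, and that transfers are matched by hash. The `reconcile` function, the `tolerance` parameter, and the sample records are all hypothetical.

```python
from decimal import Decimal


def reconcile(exchange, chain, tolerance=Decimal("0.0001")):
    """Hypothetical helper: compare exchange-reported transfers with on-chain ones.

    Assumption: both inputs map a transaction hash to a Decimal amount.
    Returns a dict mapping each unmatched or mismatched hash to a reason.
    """
    breaks = {}
    # Walk the union of hashes so a record missing from either side is caught.
    for tx in sorted(exchange.keys() | chain.keys()):
        if tx not in chain:
            breaks[tx] = "missing on chain"
        elif tx not in exchange:
            breaks[tx] = "missing on exchange"
        elif abs(exchange[tx] - chain[tx]) > tolerance:
            breaks[tx] = "amount mismatch"
    return breaks


# Made-up records, for illustration only.
exchange_records = {
    "0xa1": Decimal("1.5"),
    "0xb2": Decimal("2.0"),
    "0xc3": Decimal("0.75"),
}
chain_records = {
    "0xa1": Decimal("1.5"),
    "0xb2": Decimal("1.9995"),
    "0xd4": Decimal("3.0"),
}

for tx, reason in reconcile(exchange_records, chain_records).items():
    print(tx, reason)
```

`Decimal` keeps binary floating-point rounding from showing up as a false mismatch. A real check would likely also need to account for fees, multiple assets, and transfers that are still unconfirmed.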