3 min read

Middle office: Compliance and legal

Compliance teams work with Claude to prepare alert queues, review expert-call transcripts, answer policy questions, run a first pass on marketing materials, and track regulatory change. Counsel ask it to review trading agreements, deal agreements, and side letters, and to draft answers to the business’s questions about fund documents, which counsel then review.

Main use cases

Reviewing surveillance alerts and expert-call transcripts

Surveillance systems flag trades and messages that might break a rule, and most flags turn out to be false alarms. Claude reads each flagged item, rates how likely it is to be a real problem, and drafts a reasoned recommendation to close or escalate it. The compliance officer makes the final call from that write-up. Claude also flags possible material nonpublic information (MNPI) in expert-call transcripts for the compliance officer to review.
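
A minimal sketch of this triage step might look like the following. It shows alerts being rated, given a draft recommendation, and sorted, with the decision itself left to the officer. The names, the 0.3 threshold, and the `review` callable (a stand-in for whatever call the firm makes to Claude) are all hypothetical.

```python
from dataclasses import dataclass
from typing import Callable, Optional


@dataclass
class Alert:  # hypothetical shape of a surveillance alert
    alert_id: str
    text: str


@dataclass
class Draft:  # hypothetical write-up handed to the compliance officer
    alert_id: str
    likelihood: float  # rated chance that this is a real problem, 0 to 1
    recommendation: str  # "close" or "escalate"
    reasons: list[str]
    officer_decision: Optional[str] = None  # left empty for the officer to fill in


def prepare_queue(
    alerts: list[Alert],
    review: Callable[[Alert], tuple[float, list[str]]],
    escalate_at: float = 0.3,  # assumed threshold; a firm would set its own
) -> list[Draft]:
    drafts = []
    for alert in alerts:
        likelihood, reasons = review(alert)
        if not 0.0 <= likelihood <= 1.0:
            raise ValueError(f"rating out of range for {alert.alert_id}")
        # A rating that arrives without reasons is never drafted as a close.
        escalate = likelihood >= escalate_at or not reasons
        recommendation = "escalate" if escalate else "close"
        drafts.append(Draft(alert.alert_id, likelihood, recommendation, reasons))
    # Put the most likely problems at the top of the officer's queue.
    return sorted(drafts, key=lambda d: d.likelihood, reverse=True)


def stub_review(alert: Alert) -> tuple[float, list[str]]:
    """Hypothetical stand-in for the model call, so the sketch runs offline."""
    if "unannounced" in alert.text:
        return 0.8, ["Message refers to an unannounced event"]
    return 0.05, ["Routine scheduling message"]


queue = prepare_queue(
    [Alert("A1", "Moving our call to 3pm"), Alert("A2", "About the unannounced merger")],
    stub_review,
)
for draft in queue:
    print(draft.alert_id, draft.recommendation, draft.reasons)
```

Every alert stays in the queue, including those drafted as a close, so none is dismissed without the officer seeing it.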

Relaying pre-clearance decisions and answering policy questions

Employees ask Claude, “Can I trade this?” The firm’s pre-clearance system checks the restricted list and holding-period rules and makes the decision; Claude only relays the outcome and logs the exchange. The same assistant can also answer questions about the compliance manual, citing its sources.
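
One way to picture this division of labor is a rough sketch in which fixed rules produce the decision and the assistant layer passes it along unchanged. The function names, the tickers, and the 30-day holding period are illustrative assumptions, not any firm’s actual policy or system.

```python
from datetime import date
from typing import Optional

RESTRICTED_LIST = {"ACME"}  # hypothetical restricted ticker
MIN_HOLD_DAYS = 30  # assumed holding period


def preclear(ticker: str, side: str, acquired: Optional[date], today: date) -> tuple[bool, str]:
    """Hypothetical pre-clearance system: the only place a decision is made."""
    if ticker in RESTRICTED_LIST:
        return False, "the security is on the restricted list"
    # The holding period applies to sales of a position with a known purchase date.
    if side == "sell" and acquired is not None and (today - acquired).days < MIN_HOLD_DAYS:
        return False, f"the {MIN_HOLD_DAYS}-day holding period has not passed"
    return True, "no rule blocks this trade"


def relay(
    employee: str, ticker: str, side: str, acquired: Optional[date], today: date, log: list[dict]
) -> str:
    """Hypothetical assistant layer: reports the outcome and logs the exchange."""
    approved, reason = preclear(ticker, side, acquired, today)
    reply = f"{'Approved' if approved else 'Denied'}: {reason}."
    log.append(
        {
            "date": today.isoformat(),
            "employee": employee,
            "request": f"{side} {ticker}",
            "approved": approved,
            "reply": reply,
        }
    )
    return reply


log: list[dict] = []
print(relay("jdoe", "ACME", "buy", None, date(2025, 3, 3), log))
print(relay("jdoe", "WIDG", "sell", date(2025, 2, 20), date(2025, 3, 3), log))
```

Because `relay` has no branch that can change `approved`, the answer an employee receives always traces back to the firm’s own rules.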

Reviewing agreements and tracking investor obligations

Claude checks trading and deal agreements against the firm’s playbook, flags deviations, and drafts redlines. Anthropic’s open-source legal plugin for Claude and Claude Code includes a ready-made command for this review. For side letters and limited partnership agreements (LPAs), Claude extracts the terms into an obligations matrix, which the team uses for most-favored-nation elections, fee checks, and investor reporting.
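
To make the obligations matrix concrete, here is a small sketch that arranges already-extracted terms by topic and investor, then lists candidates for a most-favored-nation election. The field names and sample terms are hypothetical. It also assumes a size-based clause, under which an investor may elect terms granted to investors with equal or smaller commitments; actual clauses vary by fund.

```python
from dataclasses import dataclass


@dataclass(frozen=True)
class Term:  # hypothetical record extracted from a side letter or LPA
    investor: str
    commitment_musd: int  # commitment in millions of US dollars
    topic: str
    value: str
    source: str  # document and clause, so counsel can check the extraction


def obligations_matrix(terms: list[Term]) -> dict[str, dict[str, list[Term]]]:
    """Group terms as topic -> investor -> terms."""
    matrix: dict[str, dict[str, list[Term]]] = {}
    for term in terms:
        matrix.setdefault(term.topic, {}).setdefault(term.investor, []).append(term)
    return matrix


def mfn_candidates(terms: list[Term], investor: str, commitment_musd: int) -> list[Term]:
    # Assumption: only terms given to other investors of equal or smaller size qualify.
    return [
        term
        for term in terms
        if term.investor != investor and term.commitment_musd <= commitment_musd
    ]


# Made-up sample terms, for illustration only.
terms = [
    Term("Investor A", 50, "reporting", "monthly exposure report", "A side letter, s.2"),
    Term("Investor B", 200, "fees", "reduced management fee", "B side letter, s.4"),
    Term("Investor C", 100, "reporting", "quarterly holdings report", "C side letter, s.3"),
]
matrix = obligations_matrix(terms)
for term in mfn_candidates(terms, "Investor C", 100):
    print(term.topic, term.value, term.source)
```

Keeping the source clause on each term lets counsel verify an entry against the original document, and apply any carve-outs, before an election goes out.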

Keeping records of AI use, reviewing marketing materials, and tracking regulatory change

The firm captures prompts and responses in its compliance archive, either through its own cloud logging or through Anthropic’s Compliance API (on Enterprise plans). Claude gives outbound decks and letters a first-pass check against the SEC Marketing Rule, and it maps new regulatory releases to the compliance calendar and to the policies they affect.
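
For the logging route, the idea can be sketched as a thin wrapper that writes one record per exchange. This is an application-side illustration only and does not use the Compliance API. The `archived` helper, the record fields, and the stubbed model call are assumptions, and an in-memory buffer stands in for the archive.

```python
import io
import json
from datetime import datetime, timezone
from typing import Callable, TextIO


def archived(call_model: Callable[[str], str], archive: TextIO) -> Callable[[str, str], str]:
    """Hypothetical helper: wrap a model call so each exchange is recorded."""

    def ask(user: str, prompt: str) -> str:
        # Assumed record layout; a firm would match its own retention schema.
        record = {
            "at": datetime.now(timezone.utc).isoformat(),
            "user": user,
            "prompt": prompt,
            "response": None,
        }
        try:
            record["response"] = call_model(prompt)
            return record["response"]
        finally:
            # Runs even if the call raises, so failed requests are recorded too.
            archive.write(json.dumps(record) + "\n")

    return ask


archive = io.StringIO()  # stand-in for the firm's compliance archive
ask = archived(lambda prompt: "stubbed response", archive)  # stub for the model call
ask("jdoe", "First-pass check of the investor letter")
print(archive.getvalue())
```

One JSON object per line is easy to forward to a logging service, though a production archive would also need access controls and retention rules that this sketch leaves out.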

Outcome: Compliance officers can focus on deciding cases instead of assembling them, counsel can spend more of their time on negotiation, and the firm has a record of its AI use.