Middle office: Operations

Operations work suits agents because it’s high-volume and rule-bound, and teams already measure it. Agents investigate breaks and watch shared inboxes, and the operations team directs their work. Reconciliation is the usual place to start.

Main use cases

Reconciling positions and investigating breaks

A scheduled agent pulls files from prime brokers, administrators, exchanges, and custodians, or reads on-chain balances. Code then matches the positions, trades, and cash. For each break, the agent checks how similar breaks were resolved before, opens a case, and drafts the follow-up.
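
A minimal sketch of the matching step for positions, assuming both sides have already been loaded into dictionaries keyed by (account, instrument). The `Break` type, the break kinds, the `reconcile` function, the zero tolerance, and the sample figures are all hypothetical; a real setup would likely match on more fields and cover trades and cash too.

```python
from dataclasses import dataclass
from decimal import Decimal
from typing import Optional


@dataclass(frozen=True)
class Break:
    """Hypothetical record of one position that does not match."""
    key: tuple  # (account, instrument)
    kind: str
    internal: Optional[Decimal]
    external: Optional[Decimal]


def reconcile(internal, external, tolerance=Decimal("0")):
    """Return a Break for every key that is one-sided or differs beyond tolerance."""
    breaks = []
    # Walk the union of keys so positions present on only one side are caught.
    for key in sorted(internal.keys() | external.keys()):
        ours, theirs = internal.get(key), external.get(key)
        if ours is None:
            kind = "missing_internal"
        elif theirs is None:
            kind = "missing_external"
        elif abs(ours - theirs) > tolerance:
            kind = "quantity_mismatch"
        else:
            continue  # Matched: nothing for the agent to investigate.
        breaks.append(Break(key, kind, ours, theirs))
    return breaks


# Illustrative data only.
book = {("FUND1", "AAA"): Decimal("100"), ("FUND1", "BBB"): Decimal("50")}
broker = {
    ("FUND1", "AAA"): Decimal("100"),
    ("FUND1", "BBB"): Decimal("45"),
    ("FUND1", "CCC"): Decimal("10"),
}

breaks = reconcile(book, broker)
for b in breaks:
    print(b.key, b.kind, b.internal, b.external)
```

Keeping the match in code makes it repeatable, and the agent only picks up the list of breaks that comes out.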

Handing shared-inbox triage to an agent

The operations team has an agent watch its shared mailboxes. The agent sorts and routes incoming requests, answers routine internal ones from systems of record, and escalates to the team any request close to its deadline.
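
One way to picture the decision the agent makes for each message, assuming it has already labeled the request with a category and a deadline. The category names, queue names, and two-hour escalation window below are made up for illustration, and each team would set its own.

```python
from dataclasses import dataclass
from datetime import datetime, timedelta
from typing import Optional

# Hypothetical categories and queues.
ROUTINE = {"position_query", "cash_balance_query"}
QUEUES = {"settlement": "settlements", "corporate_action": "corp-actions"}


@dataclass(frozen=True)
class Request:
    category: str
    internal: bool  # True if the sender is inside the firm.
    deadline: Optional[datetime] = None


def triage(req, now, window=timedelta(hours=2)):
    """Decide whether to escalate, answer, or route a request."""
    # Deadlines are checked first; overdue requests also fall inside the window.
    if req.deadline is not None and req.deadline - now <= window:
        return "escalate"
    # Only routine requests from internal senders are answered directly.
    if req.internal and req.category in ROUTINE:
        return "answer"
    # Everything else goes to a queue, with a catch-all for unknown categories.
    return "route:" + QUEUES.get(req.category, "ops-general")


now = datetime(2025, 1, 6, 9, 0)
inbox = [
    Request("position_query", internal=True),
    Request("position_query", internal=False),
    Request("settlement", internal=False, deadline=datetime(2025, 1, 6, 10, 0)),
    Request("settlement", internal=False, deadline=datetime(2025, 1, 7, 10, 0)),
]
decisions = [triage(r, now) for r in inbox]
print(decisions)
```

Checking the deadline first means an urgent request reaches a person even when it looks routine.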

Checking reports, notices, and confirms against the firm’s records

Claude compares broker and administrator statements against internal numbers and cites each discrepancy by page. It turns notices, confirms, and portfolio-company reporting packs into structured terms, checks them against the firm’s records, and flags mismatches for the team.
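
A rough sketch of the check itself, assuming each extracted term carries the page it came from so that a discrepancy can be cited. The `Term` type, the field names, the document name, the 0.01 tolerance, and the amounts are hypothetical.

```python
from dataclasses import dataclass
from decimal import Decimal


@dataclass(frozen=True)
class Term:
    """Hypothetical structured term extracted from a statement."""
    field: str
    value: Decimal
    page: int


def check_statement(source, terms, records, tolerance=Decimal("0.01")):
    """Compare extracted terms with internal records and return flags."""
    flags = []
    for term in terms:
        cite = f"{source}, p. {term.page}"
        expected = records.get(term.field)
        if expected is None:
            flags.append(f"{term.field}: no internal record ({cite})")
        elif abs(term.value - expected) > tolerance:
            flags.append(
                f"{term.field}: statement {term.value} vs. internal {expected} ({cite})"
            )
    # Fields the firm has on record but the statement omits have no page to cite.
    for field in sorted(records.keys() - {t.field for t in terms}):
        flags.append(f"{field}: not found in {source}")
    return flags


# Illustrative data only.
records = {"nav": Decimal("4820000.00"), "management_fee": Decimal("12500.00")}
terms = [
    Term("nav", Decimal("4820000.00"), page=1),
    Term("management_fee", Decimal("12750.00"), page=3),
]
flags = check_statement("Admin statement", terms, records)
print(flags)
```

With the page attached, a reviewer can go straight to the source line instead of rereading the whole statement.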

Briefing the team before market open

By the time the desk arrives, Claude has drafted a one-page brief covering overnight breaks, fails, margin calls, escalations, and the follow-up for each break.
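
As a sketch, the skeleton of such a brief might be assembled like this, assuming overnight items arrive tagged by section. The `Item` type, the layout, and the sample entries are assumptions for illustration.

```python
from dataclasses import dataclass
from typing import Optional

SECTIONS = ["breaks", "fails", "margin calls", "escalations"]


@dataclass(frozen=True)
class Item:
    """Hypothetical overnight item."""
    section: str
    summary: str
    follow_up: Optional[str] = None


def build_brief(items):
    """Group items under fixed sections, showing a follow-up for each break."""
    lines = ["Pre-open brief"]
    for section in SECTIONS:
        entries = [i for i in items if i.section == section]
        # Empty sections still appear, with a count of zero.
        lines.append(f"{section.capitalize()} ({len(entries)})")
        for entry in entries:
            line = f"  - {entry.summary}"
            if section == "breaks":
                # Make a missing follow-up visible rather than leaving it blank.
                line += f" | follow-up: {entry.follow_up or 'NOT SET'}"
            lines.append(line)
    return "\n".join(lines)


# Illustrative data only.
overnight = [
    Item("breaks", "FUND1 BBB quantity differs by 5", "query sent to broker"),
    Item("margin calls", "FUND2 call due at 11:00"),
]
brief = build_brief(overnight)
print(brief)
```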

Outcome: The operations team works through the breaks that need judgment, while agents handle routine work like inbox triage and statement checks.