3 min read

Middle office: Risk management

Risk teams are building agents that keep context from one day to the next. A typical agent works alongside the risk managers, using the firm’s data to help them explain each day’s changes in risk across asset classes.

Main use cases

Drafting daily risk commentary

Each morning, an agent reads positions, sensitivities, and market data, along with the results of the firm’s coded checks against its risk limits, investment guidelines, and concentration limits. It explains what changed by desk and asset class, flags positions close to a limit, and drafts the sign-off commentary. It answers risk managers’ follow-up questions with the context of prior days, and it logs the reasoning behind everything it produces.
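One way to prepare the facts behind that commentary is to compute the day-over-day changes in code and attach the results of the coded checks, so the agent explains numbers it did not have to calculate. This is a minimal sketch, assuming exposures are additive and already expressed in one reporting currency. The `Position` fields, the status labels, and all figures are hypothetical.

```python
from collections import defaultdict
from dataclasses import dataclass


@dataclass(frozen=True)
class Position:
    """Hypothetical position record."""
    desk: str
    asset_class: str
    exposure: float  # assumption: additive, in one reporting currency


def aggregate(positions):
    """Sum exposure for each (desk, asset class) pair."""
    totals = defaultdict(float)
    for p in positions:
        totals[(p.desk, p.asset_class)] += p.exposure
    return dict(totals)


def morning_summary(prior, current, check_results):
    """List changes by desk and asset class, largest absolute move first."""
    before, after = aggregate(prior), aggregate(current)
    rows = [
        {
            "desk": desk,
            "asset_class": asset_class,
            # A pair missing on either day counts as zero exposure that day.
            "change": after.get((desk, asset_class), 0.0)
            - before.get((desk, asset_class), 0.0),
            # The status comes from the coded checks and is not recomputed here.
            "status": check_results.get((desk, asset_class), "unchecked"),
        }
        for desk, asset_class in sorted(before.keys() | after.keys())
    ]
    return sorted(rows, key=lambda r: abs(r["change"]), reverse=True)


# Illustrative inputs only.
prior = [Position("macro", "rates", 80.0), Position("credit", "bonds", 50.0)]
current = [
    Position("macro", "rates", 95.0),
    Position("credit", "bonds", 45.0),
    Position("macro", "fx", 10.0),
]
checks = {("macro", "rates"): "near_limit", ("credit", "bonds"): "ok"}

summary = morning_summary(prior, current, checks)
for row in summary:
    print(row)
```

Marking a pair with no check result as `unchecked`, rather than `ok`, lets the commentary call out new exposures that no limit covers yet.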

Investigating limit breaches

A program checks the firm’s positions against each risk limit and flags any breach or near-breach. For each flag, Claude identifies the trades that caused it, gives a first view of how serious it is, and drafts the escalation for the risk manager to review.
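The limit check and the evidence passed to Claude might look like the sketch below. It assumes a single absolute limit on an additive exposure and a 90% near-breach threshold. The threshold, the function names, the trade IDs, and the figures are all hypothetical.

```python
def limit_status(exposure, limit, near=0.9):
    """Classify utilization. The 0.9 near-breach threshold is an assumption."""
    utilization = abs(exposure) / limit
    if utilization > 1.0:
        return "breach"
    return "near_breach" if utilization >= near else "ok"


def investigate(opening, trades, limit):
    """Replay (trade_id, exposure change) pairs in execution order."""
    running, first_breach = opening, None
    for trade_id, change in trades:
        running += change
        # Remember the first trade after which the limit was exceeded.
        if first_breach is None and limit_status(running, limit) == "breach":
            first_breach = trade_id

    # Drivers are trades that moved exposure in the direction of the closing
    # position, ordered from largest to smallest.
    direction = 1 if running >= 0 else -1
    drivers = sorted(
        (t for t in trades if t[1] * direction > 0),
        key=lambda t: abs(t[1]),
        reverse=True,
    )
    return {
        "closing": running,
        "status": limit_status(running, limit),
        "excess": max(abs(running) - limit, 0.0),
        "first_breach": first_breach,
        "drivers": [trade_id for trade_id, _ in drivers],
    }


# Illustrative trades: exposure runs 70, 95, 90, 110 against a limit of 100.
report = investigate(70.0, [("T1", 25.0), ("T2", -5.0), ("T3", 20.0)], 100.0)
print(report["status"], report["first_breach"], report["drivers"])
# prints: breach T3 ['T1', 'T3']
```

The trade that crossed the limit (T3) is not the largest contributor (T1), so an escalation draft benefits from seeing both.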

Designing and testing new stress scenarios

Agents propose new, internally coherent scenarios, run each one through the firm’s risk engine, and explain which positions drive the P&L. Risk committees review these scenarios alongside the standard set, which replays past market events.
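To show how a scenario turns into a ranked list of P&L drivers, the sketch below swaps in a simple delta-gamma approximation for the firm’s risk engine, ignoring cross-gamma terms. The factor names, position names, sensitivities, and shocks are hypothetical.

```python
def stress_pnl(book, scenario):
    """Approximate P&L per position as delta * s + 0.5 * gamma * s**2.

    Assumption: this stands in for the firm's risk engine. A scenario that
    omits a factor the book depends on raises KeyError instead of silently
    applying a zero shock.
    """
    return {
        name: sum(
            delta * scenario[factor] + 0.5 * gamma * scenario[factor] ** 2
            for factor, (delta, gamma) in sensitivities.items()
        )
        for name, sensitivities in book.items()
    }


# Hypothetical (delta, gamma) per unit of each factor's shock.
book = {
    "equity_book": {"equity_pct": (10.0, 0.0)},
    "index_puts": {"equity_pct": (-4.0, 0.25)},
    "bond_book": {"rates_bp": (-3.0, 0.0)},
}
# Hypothetical scenario: equities fall 20% while rates rise 50 basis points.
scenario = {"equity_pct": -20.0, "rates_bp": 50.0}

pnl = stress_pnl(book, scenario)
ranked = sorted(pnl.items(), key=lambda item: item[1])  # worst loss first
print(ranked, sum(pnl.values()))
```

A second-order approximation loses accuracy as shocks grow, which is one reason to run each proposed scenario through the risk engine itself.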

Validating models and monitoring counterparties

With read-only access, Claude Code reproduces model results and compares each model’s documentation against its code to support validation reports. Scheduled agents use credit-data connectors to watch ratings, spreads, and news on prime brokers, exchanges, custodians, and other counterparties.
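Both tasks come down to comparing two sets of values and reporting the differences. This minimal sketch assumes numeric model values, a simplified rating scale without notches, and a 25 basis point spread trigger. The tolerances, field names, and data are hypothetical, and no real connector is called.

```python
import math


def reconcile(reference, observed, rel_tol=1e-6, abs_tol=1e-12):
    """Return {name: (reference, observed)} for missing or mismatched values."""
    findings = {}
    for name in sorted(reference.keys() | observed.keys()):
        a, b = reference.get(name), observed.get(name)
        if a is None or b is None or not math.isclose(
            a, b, rel_tol=rel_tol, abs_tol=abs_tol
        ):
            findings[name] = (a, b)
    return findings


# Assumption: simplified scale, ordered from strongest to weakest.
RATINGS = ["AAA", "AA", "A", "BBB", "BB", "B", "CCC"]


def counterparty_alerts(previous, latest, widen_bp=25.0):
    """Flag downgrades and spread widening of at least widen_bp (assumed)."""
    alerts = []
    for name in sorted(previous.keys() & latest.keys()):
        old, new = previous[name], latest[name]
        if RATINGS.index(new["rating"]) > RATINGS.index(old["rating"]):
            alerts.append((name, "downgrade"))
        if new["spread_bp"] - old["spread_bp"] >= widen_bp:
            alerts.append((name, "spread_widening"))
    return alerts


# Illustrative parameters as documented versus as found in the code.
findings = reconcile(
    {"confidence": 0.99, "window_days": 500},
    {"confidence": 0.99, "window_days": 250, "floor": 0.01},
)
# Illustrative readings from two scheduled runs.
alerts = counterparty_alerts(
    {"broker_a": {"rating": "A", "spread_bp": 60.0}},
    {"broker_a": {"rating": "BBB", "spread_bp": 95.0}},
)
print(findings)
print(alerts)
```

The same `reconcile` helper could compare published model results with reproduced ones, with the tolerance set to match the model’s numerical noise.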

Outcome: Risk managers review drafted commentary before they sign off, and can trace each explanation to the data as it stood that morning.
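One possible way to support that traceability is to freeze the inputs when an explanation is logged and link the two by a content hash. This is a sketch, assuming JSON-serializable inputs and an in-memory store. The `AuditLog` class and its data are hypothetical.

```python
import hashlib
import json


class AuditLog:
    """Hypothetical log that links each explanation to a frozen snapshot."""

    def __init__(self):
        self._snapshots = {}  # hash -> serialized inputs (assumed in-memory)
        self.entries = []

    def record(self, explanation, inputs):
        # Sorted keys give identical data an identical hash.
        frozen = json.dumps(inputs, sort_keys=True, separators=(",", ":"))
        snapshot_id = hashlib.sha256(frozen.encode("utf-8")).hexdigest()
        self._snapshots[snapshot_id] = frozen
        self.entries.append({"explanation": explanation, "snapshot": snapshot_id})
        return snapshot_id

    def trace(self, snapshot_id):
        """Return a fresh copy of the inputs as they were when recorded."""
        return json.loads(self._snapshots[snapshot_id])


log = AuditLog()
live_data = {"rates_exposure": 95.0}  # illustrative morning value
sid = log.record("Rates exposure rose on new trades.", live_data)
live_data["rates_exposure"] = 120.0  # the live feed moves on during the day
print(log.trace(sid))  # prints: {'rates_exposure': 95.0}
```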