Claude Resources

Chapter 17

Resources

Webinars and walkthroughs for investment teams

  • Webinar: Claude for Investing Teams
  • Webinar: Claude for Financial Services: Putting agents to work
  • Webinar: Inside Claude for Financial Advisors
  • Webinar: Best Practices: Claude for Excel and Claude for PowerPoint
  • Update your financial model after earnings

Set up and scale Claude at your firm

  • Claude for Financial Services
  • Anthropic’s financial services plugins
  • Connectors and plugins directory
  • Claude for Microsoft 365
  • Code modernization with Claude Code
  • Claude Managed Agents documentation
  • Compliance API documentation
  • Claude Enterprise Administrator Guide
  • A guide to cost visibility and control in Claude
  • Deploying Claude Across Your Organization
  • Security and compliance documentation


© 2026 Anthropic PBC
