4 min read

The AI investment firm in practice

Most investment firms now use AI. The firms getting the most from it organize their work around six best practices.

A firm already has an edge in its proprietary data, house methods, and the judgment of its senior people. But senior people only have so many hours. When they write down how they work, Claude can apply their methods to more names, deals, and decisions than they could cover alone, and draw on more sources for each one. To do that, the firm needs connected data, methods written as skills, evals that score the agent’s work, and a memory of past work. All of it belongs to the firm, and teams refine it as they work. Each new model starts from everything the firm has built.

Practices at leading firms

Record baselines

Before an agent takes on a core process, the firm records two things about the people doing that work today: how long it takes them and how often they get it right. Typical measures of time are days to close the books or hours to get from an earnings print to a position.
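
A baseline can be as simple as two numbers per process. Here is a minimal sketch, assuming the firm logs elapsed hours and a reviewer’s pass or fail for each past run. TaskRecord, Baseline, record_baseline, and the sample figures are all hypothetical.

```python
from dataclasses import dataclass
from statistics import median


@dataclass(frozen=True)
class TaskRecord:
    """One past run of the process by a person (hypothetical schema)."""
    hours: float   # elapsed time, e.g. earnings print to position
    correct: bool  # assumption: a reviewer marked the work right or wrong


@dataclass(frozen=True)
class Baseline:
    """Summary an agent would later be compared against (hypothetical)."""
    runs: int
    median_hours: float
    accuracy: float


def record_baseline(records: list[TaskRecord]) -> Baseline:
    """Reduce past human runs to a typical time and a share done correctly."""
    if not records:
        raise ValueError("a baseline needs at least one record")
    return Baseline(
        runs=len(records),
        median_hours=median(r.hours for r in records),
        accuracy=sum(r.correct for r in records) / len(records),
    )


# Made-up figures for illustration only.
history = [
    TaskRecord(6.0, True),
    TaskRecord(9.5, True),
    TaskRecord(7.0, False),
    TaskRecord(30.0, True),
]
print(record_baseline(history))
# Baseline(runs=4, median_hours=8.25, accuracy=0.75)
```

The sketch uses the median rather than the mean so that one unusually slow run, like the 30-hour one, doesn’t make the baseline easy to beat.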

Test agents on the team’s work

For each core process, the team builds a test set from its real work and scores the agent against a human baseline or a desired output. These scored tests, called evals, show when an agent can be trusted with more and which model should run a task. When a new model comes out, the same evals show whether it’s ready to adopt.
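
One way to picture an eval is as a list of past tasks, each paired with the answer the team wanted, plus a rule for grading. The sketch below assumes the task is labeling the cause of a reconciliation break. EvalCase, run_eval, the cases, and the baseline figure are hypothetical, and stub_agent is a stand-in for a real call to a model.

```python
from dataclasses import dataclass
from typing import Callable


@dataclass(frozen=True)
class EvalCase:
    """A past task and the output the team wanted (hypothetical schema)."""
    task: str
    expected: str


def exact_match(output: str, expected: str) -> bool:
    """Grade by string equality, ignoring case and surrounding whitespace."""
    return output.strip().lower() == expected.strip().lower()


def run_eval(
    agent: Callable[[str], str],
    cases: list[EvalCase],
    grade: Callable[[str, str], bool] = exact_match,
) -> float:
    """Return the share of cases the agent passes."""
    if not cases:
        raise ValueError("an eval needs at least one case")
    passed = sum(grade(agent(c.task), c.expected) for c in cases)
    return passed / len(cases)


def stub_agent(task: str) -> str:
    """Hypothetical stand-in for a model call: a crude keyword rule."""
    return "pricing" if "price" in task else "timing"


# Made-up cases and baseline for illustration only.
cases = [
    EvalCase("Cash posts a day later on our books", "timing"),
    EvalCase("Same quantity, different closing price", "pricing"),
    EvalCase("Trade at the custodian but not on our books", "missing trade"),
]
HUMAN_BASELINE = 0.9

score = run_eval(stub_agent, cases)
print(f"{score:.2f}", score >= HUMAN_BASELINE)  # 0.67 False
```

Exact matching suits tasks with a short, fixed answer. For longer work such as a memo, the team would likely pass in a different grading function, for example one that applies a rubric.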

Write down methods as skills

Senior people write down their methods, such as how they build a model or clear a reconciliation break, as skills. A skill is a set of instructions that Claude follows much as an employee would. Once a skill is written down, the whole team can work from it and the firm can improve it over time. Because the skills encode the firm’s best practices, junior employees don’t have to start from zero, and senior ones spend more of their time on judgment calls and coaching than on checking junior work.
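
To make this concrete, here is a rough sketch of what a short skill might look like. It assumes the SKILL.md layout (a folder holding a Markdown file with a name and description at the top), which is worth checking against current documentation. The skill name, its steps, and the save_skill helper are hypothetical, not any firm’s actual method.

```python
from pathlib import Path
from tempfile import TemporaryDirectory

# Hypothetical skill: the name and steps are placeholders for a house method.
SKILL_NAME = "clear-cash-break"
SKILL_TEXT = """\
---
name: clear-cash-break
description: Investigate a cash break between the ledger and the custodian statement. Use when a reconciliation shows a difference.
---
# Clearing a cash break

1. Pull both sides of the break for the same account and date.
2. Check for timing differences before looking for errors.
3. Match the remaining difference against recent trades, fees, and income.
4. Write up the cause and the supporting records.
5. Send any proposed ledger change to a person for approval.
"""


def save_skill(root: Path, name: str, text: str) -> Path:
    """Write the skill to <root>/<name>/SKILL.md (assumed layout)."""
    folder = root / name
    folder.mkdir(parents=True, exist_ok=True)
    path = folder / "SKILL.md"
    path.write_text(text, encoding="utf-8")
    return path


# A temporary folder keeps the example from leaving files behind.
with TemporaryDirectory() as tmp:
    saved = save_skill(Path(tmp), SKILL_NAME, SKILL_TEXT)
    print(saved.relative_to(tmp).as_posix())  # clear-cash-break/SKILL.md
```

Because the skill is a plain text file, the team can keep it in version control and review changes to the method the way it would review changes to code.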

Redesign roles for human-agent work

Leading firms expand existing roles and add new ones, such as skill authors, eval owners, and agent operators. They also rethink how junior staff learn the job. Because an agent can carry a task through several steps on its own, handoffs between people become simpler, both within a team and between teams.

Have Claude write the code for calculations that must be exact

Some tasks are rule-based calculations with exactly one right answer, such as whether a position breaches a risk limit or how much an investor owes in fees. These tasks run as deterministic code, so the same data always produces the same answer and the logic can be tested and audited. Claude can write that code and the tests that check it. When the code flags a problem, such as a limit breach, Claude investigates and explains which trades caused it.
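
As an example of such a calculation, here is a minimal sketch of a limit check. It assumes the rule is a cap on any one issuer as a share of net asset value (NAV), that a position exactly at the cap passes, and that the trade list covers each position in full. Trade, find_breaches, the 5% cap, and the data are hypothetical.

```python
from collections import defaultdict
from dataclasses import dataclass
from decimal import Decimal


@dataclass(frozen=True)
class Trade:
    """Hypothetical trade record; quantity is negative for a sale."""
    trade_id: str
    issuer: str
    quantity: int


def find_breaches(
    trades: list[Trade],
    prices: dict[str, Decimal],
    nav: Decimal,
    limit: Decimal,
) -> dict[str, list[str]]:
    """Map each issuer over the cap to the IDs of all trades in that issuer."""
    positions: dict[str, int] = defaultdict(int)
    trade_ids: dict[str, list[str]] = defaultdict(list)
    for t in trades:
        positions[t.issuer] += t.quantity
        trade_ids[t.issuer].append(t.trade_id)

    cap = limit * nav
    # Assumption: only exposure strictly above the cap counts as a breach.
    return {
        issuer: trade_ids[issuer]
        for issuer, qty in sorted(positions.items())
        if abs(qty * prices[issuer]) > cap
    }


# Made-up data: the cap is 5% of 1,000,000, or 50,000 per issuer.
trades = [Trade("T1", "AAA", 400), Trade("T2", "AAA", 200), Trade("T3", "BBB", 500)]
prices = {"AAA": Decimal("100"), "BBB": Decimal("100")}
breaches = find_breaches(trades, prices, Decimal("1000000"), Decimal("0.05"))
print(breaches)  # {'AAA': ['T1', 'T2']}
```

Decimal avoids binary floating-point rounding, which matters for a position like BBB that sits exactly at the cap. The code only decides whether there is a breach; the trade IDs it returns give Claude a starting point for the explanation.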

Switch to a new model once it matches the current one on evals

When a new model is released, firms run the same evals on it and compare its scores with the current model’s. They keep skills current and keep Claude connected to their data providers and internal systems, so the evals are ready to run. If the scores hold, they upgrade to the new model. If the scores drop, they adjust the instructions and skills and test again until the new model meets or exceeds the performance of its predecessor.
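
The upgrade decision can be sketched as a simple gate. This version assumes one score per eval, where higher is better, and requires the new model to match or beat the current one on every eval. The function names, eval names, and scores are hypothetical.

```python
def regressions(current: dict[str, float], candidate: dict[str, float]) -> list[str]:
    """List evals where the new model scores lower or was not run at all."""
    return sorted(
        name
        for name, score in current.items()
        if name not in candidate or candidate[name] < score
    )


def should_upgrade(current: dict[str, float], candidate: dict[str, float]) -> bool:
    """Assumed rule: upgrade only when no eval has regressed."""
    return not regressions(current, candidate)


# Made-up eval names and scores for illustration only.
current = {"earnings_summary": 0.88, "break_clearing": 0.92}
first_try = {"earnings_summary": 0.93, "break_clearing": 0.89}
after_skill_edits = {"earnings_summary": 0.93, "break_clearing": 0.92}

print(regressions(current, first_try))             # ['break_clearing']
print(should_upgrade(current, after_skill_edits))  # True
```

Checking each eval separately keeps a gain on one process from hiding a drop on another, and the list of regressions points to the skills that need work. Model outputs can vary between runs, so a firm might average several runs per eval before comparing.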