Chapter 16

The Claude stack on the buy side

Different teams within a firm use different Claude products: Claude Code for everyone who writes code, the Claude app and Claude for Microsoft 365 for investment and operations staff, Claude Enterprise with financial-data connectors for research, and the Claude Agent SDK (software development kit) for the agents the firm builds itself.

Claude products

Claude Code

Engineers work with Claude Code in the firm’s codebase from the terminal, a code editor, the browser, or Slack. They ask it to map a repository, modernize legacy code, or turn a ticket into a pull request with changes across many files.
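
A terminal request such as mapping a repository can also be scripted. The following is a minimal sketch, assuming the claude command-line tool is installed and signed in, and that its -p, --output-format, and --allowedTools flags and the "result" field of its JSON output behave as in current documentation (worth checking against the installed version). The prompt and the helper names are hypothetical.

```python
import json
import shlex
import subprocess

# Hypothetical prompt and tool list; adapt both to the firm's codebase.
PROMPT = "Map this repository: list the main modules and how they depend on each other."
READ_ONLY_TOOLS = ["Read", "Grep", "Glob"]


def build_command(prompt, tools):
    """Assemble a non-interactive Claude Code call as an argument list."""
    return [
        "claude",
        "-p", prompt,                       # print mode: answer once, then exit
        "--output-format", "json",          # machine-readable output
        "--allowedTools", ",".join(tools),  # tools approved in advance
    ]


def map_repository(repo_dir):
    """Run the call inside repo_dir and return the answer text."""
    done = subprocess.run(
        build_command(PROMPT, READ_ONLY_TOOLS),
        cwd=repo_dir, capture_output=True, text=True, check=True,
    )
    # Assumption: the JSON output carries the final answer under "result".
    return json.loads(done.stdout)["result"]


# Show the command without running it.
print(shlex.join(build_command(PROMPT, READ_ONLY_TOOLS)))
```

Approving only read-only tools suits a mapping task, which has no reason to edit files.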

Claude and Claude Enterprise

In Claude Enterprise, teams ask questions across the firm’s research, data, and documents and get answers with citations. Analysts ask Claude to get them up to speed on a name or draft a first take.

Claude can also take on longer tasks as an agent when someone gives it a goal, such as the overnight earnings run or a due-diligence questionnaire. It shows each step as it works across files and the browser, and it can run tasks on a schedule. On Enterprise plans, an owner turns on cloud sessions for the teams that need them, so scheduled tasks can run overnight with no one at a desk.

Anthropic’s financial services plugins add finance skills and connectors for data providers such as FactSet, S&P Global, LSEG, Morningstar, PitchBook, and Moody’s, though each provider may require its own subscription. Other connectors link Claude to Snowflake, Databricks, and the firm’s own systems through the Model Context Protocol (MCP).
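
To show what an MCP connector to an in-house system does, here is a minimal sketch of two JSON-RPC messages at its core: one that lists the available tools and one that calls a tool. The get_position tool, the ticker, and the share count are hypothetical. The sketch leaves out the initialization handshake, transport, and authentication, which a real server would normally get from an MCP SDK.

```python
import json

# Hypothetical stand-in for the firm's position-keeping system.
POSITIONS = {"ACME": 12000}

# Hypothetical tool, described by a JSON Schema so the model knows its inputs.
TOOLS = [{
    "name": "get_position",
    "description": "Return the firm's current share position in a ticker.",
    "inputSchema": {
        "type": "object",
        "properties": {"ticker": {"type": "string"}},
        "required": ["ticker"],
    },
}]


def handle(message):
    """Answer one JSON-RPC request string with a JSON-RPC response string."""
    request = json.loads(message)
    reply = {"jsonrpc": "2.0", "id": request["id"]}
    method = request["method"]
    if method == "tools/list":
        reply["result"] = {"tools": TOOLS}
    elif method == "tools/call" and request["params"]["name"] == "get_position":
        ticker = request["params"]["arguments"]["ticker"]
        found = ticker in POSITIONS
        text = f"{ticker}: {POSITIONS[ticker]} shares" if found else f"No position in {ticker}"
        # A failed lookup is a tool result flagged isError, so the model can read it.
        reply["result"] = {"content": [{"type": "text", "text": text}], "isError": not found}
    elif method == "tools/call":
        reply["error"] = {"code": -32602, "message": "Unknown tool"}
    else:
        reply["error"] = {"code": -32601, "message": "Method not found"}
    return json.dumps(reply)


call = {"jsonrpc": "2.0", "id": 1, "method": "tools/call",
        "params": {"name": "get_position", "arguments": {"ticker": "ACME"}}}
print(handle(json.dumps(call)))
```

In this arrangement the data stays behind the firm’s server, and the model sees only what each tool chooses to return.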

Claude for Microsoft 365

Claude for Microsoft 365 works inside Excel, PowerPoint, and Word. In Excel, it builds and edits models while keeping formula relationships intact, cites the cells behind its answers, and traces errors to their root cause. When an analyst moves from the model to a memo or a deck, Claude keeps the context.
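
One way to picture tracing an error to its root cause is as a walk back through a cell’s precedents until it reaches an error cell whose own inputs are clean. The sketch below illustrates that idea only; it is not how the product is built. The sheet and helper names are hypothetical, and it assumes single-cell references on one sheet, with no ranges or named cells.

```python
import re

# Hypothetical sheet: cell -> (formula or None, displayed value).
SHEET = {
    "B1": (None, 100),            # net income
    "B2": (None, 0),              # share count, entered as zero by mistake
    "B3": ("=B1/B2", "#DIV/0!"),  # earnings per share
    "B4": (None, 15),             # target multiple
    "B5": ("=B3*B4", "#DIV/0!"),  # price target, inherits the error
}


def precedents(sheet, cell):
    """Return the cells a formula refers to (assumes single-cell references)."""
    formula = sheet[cell][0] or ""
    refs = re.findall(r"\b[A-Z]{1,3}[0-9]+\b", formula.replace("$", ""))
    return [ref for ref in refs if ref in sheet]


def is_error(sheet, cell):
    value = sheet[cell][1]
    return isinstance(value, str) and value.startswith("#")


def root_causes(sheet, start):
    """Depth-first walk to error cells whose precedents are all error-free."""
    roots, seen, stack = [], set(), [start]
    while stack:
        cell = stack.pop()
        if cell in seen or not is_error(sheet, cell):
            continue
        seen.add(cell)  # also guards against circular references
        upstream = [p for p in precedents(sheet, cell) if is_error(sheet, p)]
        if upstream:
            stack.extend(upstream)
        else:
            roots.append(cell)
    return sorted(roots)


print(root_causes(SHEET, "B5"))  # prints ['B3']
```

The error shows up in B5 but starts in B3, whose inputs B1 and B2 are the cells to check.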

Claude Design and Claude Slides

Given a description, Claude Design builds a first draft of a one-pager or prototype on the firm’s design system. For presentations, Claude Slides drafts the deck from notes, reports, or earlier work in a conversation. Drafts from either can be exported to PowerPoint or PDF. Both products are in beta, and Enterprise admins choose when to turn them on.

Claude Agent SDK and Claude Managed Agents

The Claude Agent SDK packages the agent loop behind Claude Code as a library, so the firm’s developers can build their own agents for research, risk, reconciliation, or surveillance that work with the firm’s data and follow its methods. The firm can run those agents in its own environment or have Anthropic host them through Claude Managed Agents (beta).
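
The general shape of an agent loop can be sketched with a reconciliation task: the model picks a tool, the loop runs it and feeds back the result, and the cycle repeats until the model answers. This is a generic illustration, not the SDK’s API. A scripted function stands in for the model, and the message format, tool, and positions are all hypothetical.

```python
# Hypothetical share positions from two sets of records.
INTERNAL = {"ACME": 1000, "GLOBEX": 500}
CUSTODIAN = {"ACME": 1000, "GLOBEX": 450}


def find_breaks():
    """Hypothetical tool: internal minus custodian quantity, where they differ."""
    tickers = sorted(set(INTERNAL) | set(CUSTODIAN))
    diffs = {t: INTERNAL.get(t, 0) - CUSTODIAN.get(t, 0) for t in tickers}
    return {t: d for t, d in diffs.items() if d != 0}


TOOLS = {"find_breaks": find_breaks}


def scripted_model(messages):
    """Stand-in for a model call: request the tool once, then summarize."""
    last = messages[-1]
    if last["role"] == "user":
        return {"tool": "find_breaks", "args": {}}
    return {"answer": f"Position breaks: {last['content']}"}


def run_agent(goal, model, tools, max_turns=5):
    """Alternate model decisions and tool calls until the model answers."""
    messages = [{"role": "user", "content": goal}]
    for _ in range(max_turns):  # the cap keeps an unattended run bounded
        step = model(messages)
        if "answer" in step:
            return step["answer"]
        result = tools[step["tool"]](**step["args"])
        messages.append({"role": "assistant", "content": step})
        messages.append({"role": "tool", "content": result})
    raise RuntimeError("No answer within the turn limit")


print(run_agent("Reconcile today's positions", scripted_model, TOOLS))
# prints Position breaks: {'GLOBEX': 50}
```

With the loop supplied by a library, the firm’s own work goes mostly into the tools and instructions, where its data and methods live.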

Claude Tag: @Claude in Slack

Claude Tag brings Claude into Slack threads, where several people can work with it at once. Engineers can tag in Claude and the principal engineers involved to triage a break, and an investment team can work through an idea together. Claude reads the thread, answers with the firm’s data, takes on longer tasks, and posts updates in the thread.

Open-source plugins

Anthropic publishes plugins for financial services (equity research, financial analysis, private equity, and fund administration), for legal and finance teams, and for code modernization. Each one is a starting point that the firm can adapt to its house methods.
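
Adapting a plugin can be as small as adding one skill that records a house method. The sketch below assumes the plugin keeps each skill in skills/NAME/SKILL.md with name and description front matter, which is worth confirming against the plugin being adapted. The skill name, its wording, and the helper are hypothetical.

```python
import json
import tempfile
from pathlib import Path


def add_skill(plugin_dir, name, description, instructions):
    """Write a skill file into a local copy of a plugin and return its path."""
    # Assumption: skills live in skills/<name>/SKILL.md inside the plugin.
    path = Path(plugin_dir) / "skills" / name / "SKILL.md"
    path.parent.mkdir(parents=True, exist_ok=True)
    # json.dumps yields a double-quoted string, which is also valid YAML.
    header = f"---\nname: {name}\ndescription: {json.dumps(description)}\n---\n"
    path.write_text(f"{header}\n{instructions}\n", encoding="utf-8")
    return path


# Hypothetical house method, written to a temporary folder for illustration.
with tempfile.TemporaryDirectory() as folder:
    skill = add_skill(
        folder,
        "house-earnings-note",
        "Use when drafting a first take after an earnings release.",
        "Lead with results versus our estimates, then cite the source for each figure.",
    )
    print(skill.read_text(encoding="utf-8"))
```

Because the method is a plain text file, the firm can review and version it like any other code.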