The new operating model
The same working day, before and after Claude takes on routine work
A day at any seat at the firm
For any team in a financial firm, the working day mixes four kinds of routine work with decisions that need human input. Before AI, people had to do both. Now Claude can take on the routine work while people focus on decisions and other work that requires judgment.
| SEAT | CLAUDE TAKES ON | STAYS WITH THE TEAM |
|---|---|---|
| Front office | | |
| Research and diligence | Reading filings, model updates, first drafts of notes | Thesis, conviction, management access |
| Quantitative research | Data exploration, signal code, backtests | Coming up with new ideas to test |
| Portfolio management and deals | Morning brief, what-ifs, diligence checks | Judgment, market view, which deals to do |
| Trading and execution | Pre-market prep, parsing dealer runs, fill forensics | Pricing, hedging, when to step in |
| Middle office | | |
| Risk management | Daily commentary, breach notes, scenarios | Which risks matter, when to escalate |
| Compliance and legal | Alert case prep, first-pass reviews | The call on each case, negotiation |
| Operations | Break investigation, inboxes, statement checks | Which breaks matter |
| Back office | | |
| Fund finance and treasury | Close prep, shadow NAV tie-outs, fee checks | Valuation calls, the administrator relationship |
| Investor relations | Questionnaires, letters, meeting prep | Investor relationships and messaging |
| Engineering, data, and security | Migrations, tests, code review, alert triage | Architecture, what ships |